# Working in this repository

Context for contributors (human or AI) on how this SDK is put together, plus the things reviews most often come back to. Setup instructions live in [CONTRIBUTING.md](CONTRIBUTING.md).

## Overview

The official Python SDK for the Claude API (`anthropic` on PyPI). This is the v1 line: it is built on `httpx2` and needs Python 3.10 or later (`requires-python` in `pyproject.toml`).

Most of it is generated from the OpenAPI spec. Hand-written helpers, tool runners, credentials, and middleware sit on top.

### Who owns which files

- **`src/anthropic/lib/`, `examples/`, and `tests/lib/` are hand-written.** The generator never touches them.
- **Everything else comes from the generator, with custom code mixed in.** Generated files carry no marker comment. Hand-written methods, imports, and whole blocks sit inside many of them, including core modules such as `_client.py` and `_base_client.py`. So a file's location doesn't tell you who owns a given line. The next section says how to tell.
- **`.stats.yml` and `.github/workflows` are generator-owned too.** Avoid editing them, because the next codegen push rewrites them and a change tends to conflict.
- **`src/anthropic/_vendor/` is vendored.** Re-copy it from upstream rather than editing it. Each package's `NOTICE.md` lists any local changes, so carry those over when you re-copy.
- **Release-please writes `src/anthropic/_version.py`, `.release-please-manifest.json`, and `CHANGELOG.md`.** It rewrites them in each release PR, so a manual edit is overwritten or conflicts with it.

### Editing generated files

- **Check whether a line is generated before you change it.** Every commit the generator produced carries a `Stainless-Generated-From: <sha>` trailer, and a hand-written commit has none. The SHA is the generator's own output for that commit, with no custom code in it.
  - Find the latest one with `git log -1 --grep='Stainless-Generated-From' --format='%(trailers:key=Stainless-Generated-From,valueonly)'`.
  - Fetch it with `git fetch origin <sha>`, then diff a file against it: `git diff <sha> -- src/anthropic/resources/messages/messages.py`.
  - Lines that appear only on your side (the `+` lines of that diff) are custom code. If the line you want to change is in the generated commit, the fix probably belongs in the generator (see below).
- **Where the lines go matters, not how many.** Edits to generated files survive regeneration, because new generator output is merged with them, but the merge can conflict.
  - Changing lines the generator writes, such as a method's parameters or the way it builds the request, is likely to conflict the next time the spec changes.
  - Adding lines of your own, such as a new method or a block inside a method body, is usually fine, even a large one. `AsyncWork.poller` and `AsyncWork.worker` in `resources/beta/environments/work.py` are whole methods added after the generated ones, with their `lib/` imports inside the method body.
- **No provenance comments.** Don't add a comment that marks code as hand-written or mentions Stainless, and remove one from a block you are already editing.
- **Fix generator-owned behaviour upstream.**
  - Broken generated plumbing (retries, SSE parsing, serialization) is a generator bug.
  - A real response the generated types can't parse is a spec bug.
  - The model name in `tests/api_resources/` comes from the spec's `example`.
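
The ownership check can be scripted. This is a minimal sketch that chains the `git` commands above for a single file. The function names are hypothetical and not part of the repository's scripts.

```python
import subprocess


def git(*args: str) -> str:
    return subprocess.run(["git", *args], check=True, capture_output=True, text=True).stdout


def added_lines(diff: str) -> list[str]:
    """Return the `+` lines of a single-file unified diff."""
    added: list[str] = []
    in_hunk = False
    for line in diff.splitlines():
        if line.startswith("@@"):
            # Everything before the first hunk is header, including the `+++` line.
            in_hunk = True
        elif in_hunk and line.startswith("+"):
            added.append(line[1:])
    return added


def custom_lines(path: str) -> list[str]:
    """Hypothetical helper: lines of `path` that the generator did not write."""
    sha = git(
        "log",
        "-1",
        "--grep=Stainless-Generated-From",
        "--format=%(trailers:key=Stainless-Generated-From,valueonly)",
    ).strip()

    git("fetch", "origin", sha)
    return added_lines(git("diff", "--no-color", sha, "--", path))
```

A generated line that was edited by hand shows up as a `-`/`+` pair, so check the `-` side too before treating a line as purely custom.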

### Branches

- **PRs target the repository's default branch.** In the public repository that is `main`. Elsewhere, don't assume its name: `gh repo view --json defaultBranchRef` shows it.
- **Don't merge into `next`.** `next` is a release branch in the public repository, and only automation writes to it: release-please runs there and merges `next` into `main` at a release. Don't open a PR against `next`, and don't merge or push to it by hand.
- **An unreleased API feature has its own branch.** Hand-written work for that feature targets the feature's branch instead of the default branch. Those branches get force-pushed, so rebase with `git rebase --onto <new-base> <old-base-sha>`.

## Build, test, lint

The entry points are `./scripts/{bootstrap,format,lint,test}`. Always use them to format, lint, and run the tests, and pass pytest arguments through `./scripts/test`. They run through `uv`, but call `uv` yourself only to add a dependency or to run an ad hoc script, never to format, lint, or test.

| Script | What it does |
| --- | --- |
| `./scripts/lint` | Runs ruff, a dependency-cap check, pyright in strict mode, mypy, and an `import anthropic` smoke test. |
| `./scripts/format` | Runs `ruff format` and `ruff check --fix`, and formats the code blocks in `README.md` and `api.md`. |
| `./scripts/test` | Runs the suite. Starts a Steady mock server on port 4010 unless `TEST_API_BASE_URL` is set. |

### Test matrix

- **Python and Pydantic versions.** `./scripts/test` runs the suite on the oldest and newest supported Python under Pydantic v2, and again under Pydantic v1 on the oldest only, because Pydantic v1 doesn't support the newest. On the newest it also runs the MCP tests against `mcp>=2`. Set `UV_PYTHON` to run one version.
- **Code must work under Pydantic v1.** Read fields with `anthropic._compat.get_model_fields`, and route other v1/v2 differences through `_compat.py` or `_models.py`.
- **No live tests run by default.** Nothing in a default run calls a real endpoint. The tests that do are skipped unless you set `ANTHROPIC_LIVE=1`.

### pytest

- **Warnings are errors.** pytest runs with `filterwarnings = error`, so a new warning fails the suite.
- **Snapshots need `-n0`.** The suite runs under xdist, so refresh snapshots with `./scripts/test --inline-snapshot=fix -n0`. Add `--http-record` to refresh HTTP snapshots.
- **`httpx` is aliased in tests only.** `tests/_alias_httpx.py` makes `import httpx` resolve to `httpx2` so that `respx` can mock the client. Everywhere else, write `import httpx2`. Only the vendored files alias it.

### Ruff

Ruff's `select` list is short.

- `T201` bans `print` outside `tests/`, `examples/`, `scripts/`, and `bin/`.
- `TID251` bans `functools.lru_cache`. Use `lru_cache` from `_utils`.
- A `noqa` for a rule that isn't selected does nothing, so don't add one.
- **Rarely silence a checker.** In this SDK a `# noqa`, `# pyright: ignore`, or `# type: ignore` usually means the code is doing something wrong. Fix the code or its types first. Suppress only when the checker is the one that is wrong, and follow the rules under Typing when you do.

### Dependencies

- **Extras are for users.** User-facing optional dependencies are extras under `[project.optional-dependencies]`. `[dependency-groups]` is for development only.
- **Missing extras raise a helpful error.** Code that needs an extra raises an error naming `pip install anthropic[<extra>]` (`MissingDependencyError`).
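
A minimal sketch of that error path. The `require` helper is hypothetical, and the class below is a stand-in for the SDK's `MissingDependencyError`, whose constructor may differ.

```python
import importlib
from types import ModuleType

from anthropic import AnthropicError


class MissingDependencyError(AnthropicError):
    """Stand-in for the SDK class; the real constructor may differ."""


def require(module: str, *, extra: str) -> ModuleType:
    """Hypothetical helper: import `module` or name the extra that provides it."""
    try:
        return importlib.import_module(module)
    except ImportError as exc:
        # Chain the original error so the failed import stays in the traceback.
        raise MissingDependencyError(
            f"`{module}` is not installed. Run `pip install anthropic[{extra}]`."
        ) from exc
```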

### Breaking changes

- **Anything importable without an underscore is public,** documented or not. So new modules, attributes, and parameters start private and are made public on purpose.
- **Don't make something public unless users need it.** Every public name has to be supported from then on. A helper, constant, or parameter stays private when only the SDK uses it, even if exposing it would be convenient.
- **Runtime behaviour is the contract.** A change only a type checker notices isn't breaking. A subtle change in what the code does at runtime is, even when every signature stays the same.
- **Keep old code working.** A rename or removal keeps an alias. A behaviour change users could depend on waits for a deprecation cycle or the next major. New implicit behaviour ships with a way to turn it off.
- **A major version is rare and a maintainer's call.** A small, technically breaking change doesn't warrant one. Describe the compatibility impact in the PR instead.

CI runs two checks. Both compare against a base: the `breaking-change-baseline` tag when the repository has one, otherwise `main`. With neither, the job skips.

- `scripts/detect-breaking-changes.py` flags public symbols removed since the base.
- `scripts/detect-breaking-changes` checks out the base's `tests/api_resources`, `tests/test_client.py`, and `tests/test_response.py`, then runs `./scripts/lint` to see whether the old tests still type-check against your branch.
- Neither sees a changed signature in a hand-written helper, so call that out yourself.
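
A toy example of why a removed-symbol check misses a changed signature. It assumes a plain comparison of top-level names, which is not necessarily how `scripts/detect-breaking-changes.py` works, and the `poll` and `drain` functions are hypothetical.

```python
import ast


def public_names(source: str) -> set[str]:
    """Top-level functions and classes whose names have no leading underscore."""
    definitions = (ast.FunctionDef, ast.AsyncFunctionDef, ast.ClassDef)
    return {
        node.name
        for node in ast.parse(source).body
        if isinstance(node, definitions) and not node.name.startswith("_")
    }


# Hypothetical module before and after a change.
base = "def poll(queue, *, timeout): ...\ndef drain(queue): ..."
head = "def poll(queue, *, timeout_seconds): ..."

# Only `drain` is reported; the renamed keyword on `poll` goes unnoticed.
removed = public_names(base) - public_names(head)
```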

### Examples

Each example is a runnable script under `examples/` against a real backend.

- Use current model IDs.
- Read configuration from the environment.
- Stay on public API.
- Leave out debug prints and workarounds.

## Sync and async

- **Two classes, same shape.** Sync and async are separate classes: `Anthropic` and `AsyncAnthropic`, `BetaFunctionTool` and `BetaAsyncFunctionTool`. Don't write one function that checks `inspect.isawaitable` or a mode flag. Share the pure logic and write two thin wrappers.
- **A fix to one twin goes to the other.** The same holds for stable and beta: `lib/streaming/_messages.py` and `_beta_messages.py`, `resources/messages/` and `resources/beta/messages/`.
- **`create` has siblings.** Behaviour added to `create`, such as the `DEPRECATED_MODELS` warning, also goes on `stream`, `parse`, and `tool_runner`.
- **Async-only helpers live on the async class only.** A helper that can only work asynchronously goes on the `Async*` resource, as `AsyncWork.worker` does. Don't add a sync method that casts the client.
- **Use `anyio`, not `asyncio`.** Async helpers use `anyio`, including `anyio.Path` and `anyio.to_thread.run_sync`, so they work under any event loop the client supports. Don't call `asyncio` directly or block on `pathlib` I/O.
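
A minimal sketch of the two-class shape, using hypothetical `Poller`, `AsyncPoller`, and `parse_status` names. The pure logic is written once, and each class only decides whether to `await`.

```python
from collections.abc import Awaitable, Callable


def parse_status(raw: str) -> str:
    """Pure logic shared by both twins (hypothetical)."""
    return raw.strip().lower()


class Poller:
    def __init__(self, fetch: Callable[[], str]) -> None:
        self._fetch = fetch

    def status(self) -> str:
        return parse_status(self._fetch())


class AsyncPoller:
    def __init__(self, fetch: Callable[[], Awaitable[str]]) -> None:
        self._fetch = fetch

    # Same method name as the sync twin; the only difference is the `await`.
    async def status(self) -> str:
        return parse_status(await self._fetch())
```

A fix to `parse_status` reaches both classes at once, and each signature tells a type checker exactly what the caller gets back.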

### Naming the async twin

- **Methods keep the sync name.** A method on an `Async*` class keeps the sync method's name: `AsyncAnthropic.close()`, not `aclose()`. Don't use the `a<name>` pattern.
- **`aclose` is for outside protocols.** It appears only where an outside protocol names it, such as `httpx2.AsyncByteStream`.
- **Functions get an `async_` prefix.** When a sync function and its async twin sit side by side, the twin is `async_<name>`, as `to_httpx_files` and `async_to_httpx_files` in `_files.py` are.

## Platform clients

- **Where they live.** The generator writes the platform clients to `src/anthropic/_cloud_clients/`, and their tests to `tests/cloud_clients/`. The modules of the same names in `lib/` only re-export them. A new client gets its own package with `_client.py` and an `__init__.py` that exports only the client classes.
- **Override `copy()`.** Each platform client overrides `copy()` and sets `with_options = copy`. It builds the copy with `self.__class__(...)`, either directly or through `super().copy(...)`, as `AnthropicAWS` does. This is how its own auth survives a copy. A new client or a new constructor argument needs the same treatment.
- **`_is_base_client()`** keeps subclasses of `Anthropic` (`AnthropicAWS`, `AnthropicFoundry`, `AnthropicGoogleCloud`) off the first-party credential chain, because they have their own auth.
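
A minimal sketch of the `copy()` rule. Both classes, the `access_token` argument, and the default timeout are hypothetical and much smaller than the real clients.

```python
from typing import TypeVar

DEFAULT_TIMEOUT = 60.0  # Hypothetical default.

_BaseT = TypeVar("_BaseT", bound="BaseExampleClient")
_PlatformT = TypeVar("_PlatformT", bound="PlatformClient")


class BaseExampleClient:
    timeout: float

    def __init__(self, *, timeout: float = DEFAULT_TIMEOUT) -> None:
        self.timeout = timeout

    def copy(self: _BaseT, *, timeout: float | None = None) -> _BaseT:
        return self.__class__(timeout=self.timeout if timeout is None else timeout)

    with_options = copy


class PlatformClient(BaseExampleClient):
    access_token: str | None

    def __init__(self, *, access_token: str | None = None, timeout: float = DEFAULT_TIMEOUT) -> None:
        super().__init__(timeout=timeout)
        self.access_token = access_token

    def copy(
        self: _PlatformT, *, timeout: float | None = None, access_token: str | None = None
    ) -> _PlatformT:
        # `self.__class__` keeps a user's subclass; forwarding the token keeps the auth.
        return self.__class__(
            access_token=self.access_token if access_token is None else access_token,
            timeout=self.timeout if timeout is None else timeout,
        )

    # The inherited alias still points at the base `copy`, so it has to be rebound.
    with_options = copy
```

Without the last line, `with_options()` would run the base implementation and return a client with no token.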

### Auth and headers

- **Arguments beat environment variables.** An explicit constructor argument beats an environment variable. Read the variable only when the argument is `None`.
- **Bearer auth uses a scoped sub-client.** A helper that authenticates with a bearer token uses a scoped sub-client from `_copy_client_with_bearer_auth`, not per-call `extra_headers`.
- **Helper telemetry headers.**
  - `x-stainless-helper` values come from `helper_header("<tag>")`, whose `StainlessHelperHeaderValue` Literal is shared with the other SDKs.
  - Combine header layers with `merge_headers`, which appends helper tags instead of overwriting them.
  - New tags are hyphenated lowercase.
  - Don't rename an existing tag, because telemetry matches on it.
- **Beta headers are added at the method level.**
  - A method for a beta API adds that API's `anthropic-beta` value by default. It is joined with the caller's `betas`, and the caller's `extra_headers` override it.
  - A helper that uses a feature behind a beta adds the value the same way, merged with the caller's.
  - Don't opt the caller into a beta the call doesn't need, because a beta changes how the API behaves.
  - Bedrock copies `anthropic-beta` into the body as `anthropic_beta`.
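
The precedence for `anthropic-beta` can be sketched as follows. The `beta_headers` function and the beta value are hypothetical. Values are comma-joined, and header names are matched case-insensitively.

```python
from collections.abc import Iterable, Mapping

FEATURE_BETA = "example-feature-2025-01-01"  # Hypothetical beta value.


def beta_headers(
    *, betas: Iterable[str] = (), extra_headers: Mapping[str, str] | None = None
) -> dict[str, str]:
    """Hypothetical helper; joins values with commas and matches header names case-insensitively."""
    extra = dict(extra_headers or {})

    # An `anthropic-beta` entry in `extra_headers`, in any casing, means the caller's value wins.
    if any(name.lower() == "anthropic-beta" for name in extra):
        return extra

    return {"anthropic-beta": ",".join([*betas, FEATURE_BETA]), **extra}
```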

## Code organization

### Layout

- **`src/anthropic/lib/` holds the hand-written code.** The helper packages are `streaming/`, `tools/`, `credentials/`, `environments/`, `middleware/`, `sessions/`, and `_parse/`. The shared modules are `_files.py`, `_retry.py`, `_scoped_client.py`, and `_stainless_helpers.py`.
- **Shared code goes in a shared module.** Code used by several tools goes in a module such as `lib/tools/_files.py`, not in a private class in one tool's file.
- **Order a file by importance.** The classes a reader came for go at the top, and small internal helpers go at the bottom.

### Public surface

- **Explicit `__init__.py` files.** A package `__init__.py` imports each public name explicitly, either re-exported as `from ._client import Foo as Foo` or listed in `__all__`, so the public surface is visible in review. Both forms are in use. Don't add star imports.
- **Re-export what users see.** Re-export every type that appears in a public signature. Keep internal helpers out of the public package.
- **One way to do each thing.** Don't add a second public function or parameter that does what an existing one already does.
- **Take the object, not its id.** When a helper needs data the caller already holds as an object, the parameter is that object. Taking only the id forces the helper to fetch the same thing again.
- **Don't remove or rename an exported symbol.** Users import it by name, so their import would fail. When something is renamed, keep the old name as an alias of the new one, as `UserLocation = UserLocationParam` does in `types/web_search_tool_20250305_param.py`.
- **Settle parameter names before a helper ships.** Keyword names are part of the public contract.
- **Retiring a parameter before a major version:**
  1. Keep it in the signature, and keep it working.
  2. Emit a `DeprecationWarning` when it's passed, with a `stacklevel` that points at the caller's line.
  3. Add a `@deprecated` overload, so type checkers flag the call too.
  4. Remove it at the next major and record the removal in `MIGRATION.md`.
- **Raise instead of warning only when the old behaviour can't be honoured at all.** `reject_unrestricted_paths` in `lib/tools/_deprecations.py` raises `TypeError`, because neither of the behaviours the flag used to select exists any more. The message says what to pass instead.
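
A minimal sketch of the runtime half of retiring a parameter (steps 1 and 2), for a hypothetical rename of `timeout_seconds` to `timeout`. The `@deprecated` overload from step 3 is left out.

```python
import warnings

DEFAULT_TIMEOUT = 60.0  # Hypothetical default.


def wait(*, timeout: float | None = None, timeout_seconds: float | None = None) -> float:
    """Hypothetical helper that returns the timeout it would use."""
    if timeout is not None and timeout_seconds is not None:
        raise ValueError("Pass `timeout` or `timeout_seconds`, not both.")

    if timeout_seconds is not None:
        # `stacklevel=2` attributes the warning to the line that called `wait`.
        warnings.warn(
            "`timeout_seconds` is deprecated. Use `timeout` instead.",
            DeprecationWarning,
            stacklevel=2,
        )
        timeout = timeout_seconds

    return DEFAULT_TIMEOUT if timeout is None else timeout
```

Each frame between the user's call and `warnings.warn`, such as a shared helper or a decorator, adds one to the `stacklevel` needed.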

### Underscore prefixes

Underscore prefixes are for public modules only.

- **In a module users import from,** such as `lib/tools/mcp.py`, only the names that make up the public API are spelled without an underscore, and `__all__` lists them. Everything else defined at module level there gets a `_` prefix: helpers, constants, and TypeVars. Imported names are the exception and keep their own spelling.
- **In a file whose own name starts with `_`,** no function, class, or constant gets an underscore prefix, because the file name already marks it private. A second underscore adds nothing and makes pyright's `reportUnusedFunction` fire on helpers used from other modules.
- **TypeVars always keep the `_T` spelling,** with the leading underscore, in both kinds of file.

### Imports

- **Relative imports inside `src/anthropic`.** Always write `from ..._models import BaseModel`, never `from anthropic... import`.
- **Imports go at the top of the module.** A lazy import needs a comment saying why, for example that it keeps an optional or host-only dependency out of `import anthropic`.
- **Group imports from the parent package.**
  - Before writing several deep imports, one module per name (`from ...types.beta.beta_stop_reason import BetaStopReason`), check whether a parent package already re-exports the names.
  - If it does, import them together from there (`from ...types.beta import BetaMessage, BetaStopReason`). `types/` and `types/beta/` re-export almost every generated model and param.
  - Go deep only for a name the parent doesn't export, such as `ParsedBetaMessage`, or when importing the parent would create a cycle.

### Data and types

- **`BaseModel` everywhere, no dataclasses.** Structured data is a `BaseModel` from `anthropic._models` everywhere, internal-only records included. Don't use `@dataclass`.
- **`construct()` skips validation.** Use `BaseModel.construct()` to hold unvalidated data instead of writing a lenient copy of the model.
- **Prefer generated types to hand-written copies.**
  - Derive lists from generated types and pin them with a tripwire test (see Tests), as `test_binary_media_types_track_generated_api_types` does.
  - A helper returns the concrete generated param type (`to_dict() -> BetaToolParam`), so a spec change becomes a type error.
- **Mark discriminated unions with `UnionDiscriminator`,** as the generated models do.

### Functions and methods

- **A function with one primary object is a method.** A function with one clear primary argument that is an instance of one of our classes is a method on that class: `tool.to_dict()`, not `tool_to_dict(tool)`.
- **Shared helpers go on the shared base.** A helper called only from classes that share a base is a private method on that base.
- **Build objects in `__init__`.** Logic that only ever builds one object goes in that object's `__init__`, not in a separate `resolve_*()` function, unless something rebuilds instances elsewhere. Less indirection is the point.

### Matching the other SDKs

- **Try to match the TypeScript and Go SDKs** on helper and option names, defaults, telemetry tags, model-visible strings, and environment variables.
- **Idiom wins over parity.** When parity and Python idiom conflict, idiom wins (a context manager over a `close` hook). Say so in the PR.
- **Keep it out of comments.** Don't write "matches the Go SDK" notes in code comments.

## Errors

### The hierarchy

`_exceptions.py` defines it.

- `AnthropicError` is the root.
- `APIStatusError` has one subclass per status and takes `.type` from the response body.
- `APIConnectionError` and `APITimeoutError` cover transport failures.
- Raising `RetryableError` opts a request into the retry policy.

### Raising

- **`AnthropicError` for SDK logic, builtins where plain Python would raise them.**
  - An error caused by logic specific to this SDK or the API is an `AnthropicError` subclass: credentials, a region, or a project that can't be resolved from the arguments, the environment, or cloud config; a failed token exchange; a missing extra.
  - An error that any Python library would raise the same way is the builtin: `TypeError` for an argument of the wrong type, `ValueError` for a value that is out of range or for arguments that can't be combined.
- **In-flight errors derive from `AnthropicError`.** That covers anything raised while a request is in flight: credential providers, auth flows, middleware, transports. The send loop wraps any other exception as `APIConnectionError`, which gets retried.
- **A family of errors gets its own subclass,** such as `WorkloadIdentityError`.
- **Repeated errors get named subclasses.** An error raised from more than one place gets a named subclass (of `ToolError` for tools), one per failure. Don't pair a message-format constant with a `make_error()` helper. A message used once can stay inline where it is raised.
- **Tools raise `ToolError`** for an expected failure. The runner sends it to the model as an `is_error` result.
- **Conflicting parameters raise, not warn.** A warning is easy to miss. Warn only when you are not also raising.
- **One message per failed check.** Include the actual value or type, so the reader can tell which check failed.
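
A minimal sketch that combines several of these rules. `ToolError` here is a stand-in for the SDK's class, and `PathNotFoundError`, `read_lines`, and `file_size` are hypothetical.

```python
from collections.abc import Mapping


class ToolError(Exception):
    """Stand-in for the SDK class; the real constructor may differ."""


class PathNotFoundError(ToolError):
    """Hypothetical named subclass, because two functions raise this failure."""

    def __init__(self, path: str) -> None:
        super().__init__(f"No file at {path!r}.")


def read_lines(files: Mapping[str, str], path: str, *, limit: int) -> list[str]:
    # An out-of-range argument is a plain Python error, and the message carries the value.
    if limit < 1:
        raise ValueError(f"`limit` must be at least 1, got {limit}.")
    if path not in files:
        raise PathNotFoundError(path)

    return files[path].splitlines()[:limit]


def file_size(files: Mapping[str, str], path: str) -> int:
    if path not in files:
        raise PathNotFoundError(path)

    return len(files[path].encode())
```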

### Retrying and secrets

- **Catch `TRANSIENT_ERRORS`, not `Exception`.** Retry loops in helpers catch `TRANSIENT_ERRORS` from `lib/_retry.py`. Catching `Exception` would also retry programming errors.
- **Keep secrets out of exceptions, logs, and reprs.** Redact token-endpoint bodies with `_redact_body`, and hold tokens in `SecretStr`.
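
A minimal sketch of a helper's retry loop. `call_with_retries` is hypothetical, and it imports `TRANSIENT_ERRORS` from `lib/_retry.py` as a module in `lib/` would.

```python
import time
from collections.abc import Callable
from typing import TypeVar

from ._retry import TRANSIENT_ERRORS

_T = TypeVar("_T")


def call_with_retries(fn: Callable[[], _T], *, max_retries: int, delay: float) -> _T:
    for _ in range(max_retries):
        try:
            return fn()
        except TRANSIENT_ERRORS:
            # Anything else, such as a `KeyError` from a bug, propagates immediately.
            time.sleep(delay)

    # The final attempt is unguarded, so its error reaches the caller.
    return fn()
```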

## Common mistakes

### Validation and safety

- **Validating what the API validates.** Let the server reject media types and lengths. If the client needs a cap for its own safety, make it configurable, as `AgentToolContext.max_image_base64_bytes` is, with `None` as the only value that turns it off.
- **Working around a missing type checker.** Assume callers use one, so don't scatter runtime validation around. Don't quietly coerce a value the types already forbid, such as reading an explicit `None` as "unset" for a parameter whose type doesn't allow `None`; drop that workaround. Where a wrong value would be a security problem, validate explicitly instead and reject anything unknown.
- **Failing open on unknown values.** A permission or security decision treats an unrecognized value as a denial. Data is different: accumulators match the event types they know and return everything else unchanged, as `lib/sessions/_accumulate.py` does.
- **Careless file I/O in tools.**
  - Read and write exact bytes.
  - Go through `_secure_fs.py`.
  - In async paths, move blocking work to a thread with `run_sync`.
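
A minimal sketch of the two opposite defaults for unknown values. The function names, decision strings, and event shapes are hypothetical.

```python
def is_allowed(decision: str) -> bool:
    # Security decision: compare against the allow value, so anything new is a denial.
    # Writing `decision != "deny"` would fail open instead.
    return decision == "allow"


def fold(event: dict[str, str], *, text_so_far: str) -> dict[str, str]:
    """Hypothetical accumulator step over hypothetical event shapes."""
    if event["type"] == "text_delta":
        return {"type": "text", "text": text_so_far + event["text"]}

    # Data: an event type this version doesn't know is returned unchanged.
    return event
```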

### Streaming accumulators

- **Merging a delta that replaces.** A field on `message_delta` replaces the snapshot's value whenever it is present, even as `[]`. Guard with `is not None`, not truthiness. A `signature_delta` also replaces.
- **Hand-listing fields with no tripwire.** `test_message_delta_fields_are_all_accumulated` and the `TRACKS_TOOL_INPUT` exhaustiveness test fail when codegen adds something the accumulator misses. Keep both the beta and stable versions passing, and add a tripwire for any new hand-written list (see Tests).
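
A minimal sketch of the replace rule. `Snapshot`, `Delta`, and the `edits` field are hypothetical, and they are plain classes only so the snippet stands alone; SDK code would use `BaseModel`.

```python
class Delta:
    """Hypothetical delta; `None` means the field was absent."""

    def __init__(self, *, edits: list[str] | None = None) -> None:
        self.edits = edits


class Snapshot:
    """Hypothetical accumulated message."""

    def __init__(self, *, edits: list[str]) -> None:
        self.edits = edits

    def apply(self, delta: Delta) -> None:
        # `if delta.edits:` would skip `[]` and leave the stale list in place.
        if delta.edits is not None:
            self.edits = delta.edits
```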

### Design

- **Matching the text of an error.** Never tell cases apart by matching text in a `TypeError` or any other exception. That text changes without notice.
- **Reading a signature when a type would do.** Prefer typing the input and branching on the type. Reading a callable's signature is sometimes needed for backwards compatibility, such as a callback written before a parameter existed, as `accepts_force_refresh` in `lib/credentials/_cache.py` does. Use `signature_without_evaluating_annotations` from `_utils` for it, not `inspect.signature`.
- **A parameter that does nothing on one path.** Don't expose it there. Callers will assume it works.
- **Defensive copies with no reason.** Check whether a copy is needed before making one. Keep it only when you can name the mutation it prevents, and pin that with a test.
- **Passing the subclass into `super().__init__()`.** To learn which members a subclass overrode, mark the base implementations with a small decorator or a private attribute and filter on that.
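
One way to detect overrides with a marker decorator, sketched with hypothetical `default_hook`, `BaseHooks`, and hook names:

```python
from collections.abc import Callable
from typing import TypeVar

_F = TypeVar("_F", bound=Callable[..., object])

HOOK_NAMES = ("on_request", "on_response")  # Hypothetical hooks.


def default_hook(fn: _F) -> _F:
    """Mark a base implementation so overrides can be told apart from it."""
    setattr(fn, "_is_default_hook", True)
    return fn


class BaseHooks:
    overridden: set[str]

    def __init__(self) -> None:
        # An override is a new function object, so it doesn't carry the marker.
        self.overridden = {
            name
            for name in HOOK_NAMES
            if not getattr(getattr(type(self), name), "_is_default_hook", False)
        }

    @default_hook
    def on_request(self) -> None: ...

    @default_hook
    def on_response(self) -> None: ...


class LoggingHooks(BaseHooks):
    def on_request(self) -> None: ...
```

`LoggingHooks().overridden` contains only `on_request`, and the subclass passes nothing up to the base.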

## Style notes

### Modern syntax and names

New code uses modern syntax and names.

- **Unions:** write `X | None` and `X | Y`, not `Optional[X]` or `Union[X, Y]`.
- **Generics:** write the builtins `list[str]`, `dict[str, Any]`, `tuple[int, ...]`, `set[str]`, and `type[T]`, not `List`, `Dict`, `Tuple`, `Set`, or `Type` from `typing`.
- **ABCs:** import `Iterable`, `Iterator`, `Callable`, `Mapping`, and the other ABCs from `collections.abc`.
- Don't churn existing code just to convert it.

### Typing

- **Use precise types.** Avoid `Any`, `object`, and `cast(Any, ...)` unless absolutely necessary. Describe an accepted shape with a Protocol.
- **Bound your TypeVars.** Give every TypeVar a `bound=` unless it is meant to be fully generic, like `_T`.
- **Exhaustive dispatch.** End a chain of branches over a union's variants with `if TYPE_CHECKING: assert_never(x)`, so a new variant is a type error for us and does nothing at runtime. Don't call `assert_never` outside `TYPE_CHECKING`, because a value this SDK version doesn't know yet would then raise in the user's code. Use a tuple with `isinstance` for multi-type checks.
- **Suppressions name their rule** (`# pyright: ignore[reportX]`) and have an obvious reason. Don't add file-wide pyright pragmas.
- **`TYPE_CHECKING` imports are for real cycles.** Put an import under `TYPE_CHECKING`, or quote an annotation, only for a real import cycle or an optional dependency.
- **Backports over version gates.** Prefer `typing_extensions` backports to code gated on the Python version. A version gate is easy to miss when the floor moves.
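
A minimal sketch of exhaustive dispatch over a hypothetical `DeltaKind` literal. The `assert_never` import is guarded here only so the snippet runs without `typing_extensions` installed; SDK code would import it normally.

```python
from typing import TYPE_CHECKING, Literal

if TYPE_CHECKING:
    # Guarded only to keep this snippet standalone.
    from typing_extensions import assert_never

DeltaKind = Literal["text", "json"]  # Hypothetical union.


def target_field(kind: DeltaKind) -> str | None:
    if kind == "text":
        return "text"
    if kind == "json":
        return "input"

    # A new member of `DeltaKind` fails type checking here, but never raises at runtime.
    if TYPE_CHECKING:
        assert_never(kind)
    return None
```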

### Classes

- **`BaseX`, not `XBase`.** Base classes are named like `BaseClient` and `BaseAPIResponse`.
- **Real abstract methods.** Declare an abstract member with `@abstractmethod`, not a body that raises `NotImplementedError`.
- **Public classes declare attribute types above `__init__`.** An internal class can just assign them in `__init__`.
- **Keyword-only constructors.** Constructors of internal helpers with several arguments are keyword-only, so arguments can't be swapped by position.

### Naming and helpers

- **Name things for what they mean,** not how they are built: `TRANSIENT_ERRORS`, not `RETRYABLE_EXCEPTION_TUPLE`.
- **Inline a helper that has one caller.** Keep one helper when the same logic appears twice.
- **Use the named constant.** A default that appears in a signature or docstring uses the named constant, not a copy of its value.

### Whitespace

- **Attribute docstrings decide the spacing.** If any attribute in a class body has a docstring, put a blank line between every attribute, documented or not. If none has one, keep them packed with no blank lines.

  ```python
  class RetryConfig(BaseModel):
      max_retries: int = DEFAULT_MAX_RETRIES
      """How many times a failed request is retried."""

      timeout: float | None = None

      retry_on: tuple[type[Exception], ...] = TRANSIENT_ERRORS
      """Errors worth retrying. Anything else is raised on the first failure."""
  ```

- **One blank line between conceptual blocks.** In a function body, keep the statements that do one step together and put a single blank line between steps: the guard clauses, the setup, the call, the handling of its result. A `return` stays with the statements that compute its value. A short body that does one thing stays packed. Don't use a comment as a separator where a blank line will do.

  ```python
  def retry_delay(self, attempt: int, *, response: httpx2.Response | None = None) -> float:
      if response is not None and (retry_after := parse_retry_after(response)) is not None:
          return min(retry_after, MAX_RETRY_DELAY)

      delay = min(INITIAL_RETRY_DELAY * 2**attempt, MAX_RETRY_DELAY)
      jitter = 1 - 0.25 * random()
      return delay * jitter
  ```

### Comments and docstrings

- **Write no comment by default.** When one is needed, keep it to a line or two stating a non-obvious why. Prefer a clearer name to a comment.
- **Docstrings use plain, complete sentences.**
- **Non-obvious attributes get a docstring.** An attribute whose use isn't obvious, such as a lock or a completion flag, gets a short `"""` docstring under it saying what it is for.
- **Document constructor arguments in `__init__`.** Put them in the `__init__` docstring, even when that repeats the class docstring, so that IDEs show them.
- **Link, don't name a file.** A docstring points users at a docs page or a file's GitHub URL, not at a bare repository file name such as `tools.md`.
- **Keep docs accurate.** Keep docstrings, `helpers.md`, and `tools.md` accurate when the API changes. Public docs are for users: call the package "Anthropic SDK for Python" and leave out internal layout.
- **Keep documentation out of `README.md`.** Don't add documentation there, or links to individual docs pages or to Markdown guides in this repository. The only documentation link is the one to the docs site. Documentation goes on [platform.claude.com/docs](https://platform.claude.com/docs).

### Markdown, not reStructuredText

Docstrings and comments are Markdown, to match the generated docstrings, which come from the Markdown descriptions in the OpenAPI spec.

- **Do:** put identifiers and literals in single backticks, examples in fenced code blocks, links as `[text](url)`, and arguments under an `Args:` heading.
- **Don't:** write reST roles (`:class:`, `:func:`, `:meth:`), double-backtick literals, `:param x:` fields, or directives such as `.. warning::`.
- Convert the reST in a docstring you are already editing. Don't churn the rest.

## Tests

### What to test

- **Fail before, pass after.** A behaviour change comes with a test that fails before it and passes after. Cover the negative branch too, so that a wrong implementation fails.
- **Cover every twin.** Cover the sync and async clients and the beta and stable modules.
- **One test per method, not a new file.** When a change adds the same support to several methods, extend one existing test per method. Don't add a new file that re-tests everything.

### Tripwire tests

A tripwire test asserts nothing about behaviour. It compares a hand-written list with the generated type it was derived from, and fails when a spec change updates the type but not the list.

- **Required for anything hand-listed from generated code.** That covers the fields an accumulator folds, the union members a tuple tracks, and the literals a map covers. Without one, a new field or variant is dropped silently.
- **The failure says what to update.** Name the hand-written code to change in the assertion message or a comment, as `test_tracks_tool_input_type_alias_is_up_to_date` does.
- **The existing ones** are `test_message_delta_fields_are_all_accumulated` and `test_tracks_tool_input_type_alias_is_up_to_date`, each in a stable and a beta version, and `test_binary_media_types_track_generated_api_types`.
- **They are a stopgap.** The goal is for the generator to emit anything that depends on generated output, so that a spec change updates it directly. Each tripwire goes away once the generator produces the code it guards. Until then, write them.
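
A minimal sketch of a tripwire for a map keyed by literals. `GeneratedMediaType` stands in for a generated type, and `EXTENSIONS` and the test name are hypothetical.

```python
from typing import Literal, get_args

# Stand-in for a type the generator writes from the spec.
GeneratedMediaType = Literal["image/png", "image/jpeg"]

# Hypothetical hand-written map that has to cover every member.
EXTENSIONS: dict[str, str] = {"image/png": ".png", "image/jpeg": ".jpg"}


def test_extensions_track_generated_media_types() -> None:
    # Equality catches both a member the spec added and one it removed.
    assert set(EXTENSIONS) == set(get_args(GeneratedMediaType)), (
        "`GeneratedMediaType` changed. Update `EXTENSIONS` to match."
    )
```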

### How to test

- **Go through the public API.** Mock HTTP with `respx` or an `httpx2.MockTransport`, and assert on the wire request and headers. Don't use `MagicMock` or call private methods, because those tests keep passing when the wire behaviour breaks.
- **Use the shared fixtures.** Use the `client` and `async_client` fixtures from `tests/conftest.py`. They point at `TEST_API_BASE_URL` and accept a strict-validation parameter. Build your own client only when the test needs specific client arguments.
- **Use pytest tools:** `monkeypatch.setenv`, `pytest.mark.parametrize`, and `pytest.mark.skipif`.
- **Streaming cases go in the fixture-based tests.** Add them to `tests/lib/streaming/`, which replays recorded responses from `fixtures/`. Don't start a new test file for them.

## Commits and pull requests

### Commits

- **Conventional Commits with a scope** drive release-please (`feat(tools):`, `fix(client):`, `chore(internal):`). The changelog sections drop untyped subjects.
- **User-visible changes get a changelog note,** even when they fix a bug. A different exception type is one such change.
- **Don't commit generator-owned files.** Don't commit `.stats.yml` or other generator-owned files from a feature branch. They conflict with the next codegen push.

### Pull requests

- **Target the default branch, never `next`.** The default branch is `main` in the public repository. See Branches.
- **One logical change per PR.** Unrelated fixes, formatting, and incidental `uv.lock` changes go elsewhere.
- **Port behaviour changes to the other SDKs,** and link the sibling PRs.
- **The description says:**
  - what was wrong, with a before-and-after example,
  - what changed,
  - how you know it works.
- **Call out** behaviour changes, wire-level changes, and cross-SDK divergence.
- **Keep it current.** Update the description when later commits change the scope.
