## Contributing to documentation

The documentation for this SDK lives at [platform.claude.com/docs/en/api/sdks/python](https://platform.claude.com/docs/en/api/sdks/python). To suggest changes, open an issue.

## Setting up the environment

### With `uv`

We use [uv](https://docs.astral.sh/uv/) to manage dependencies because it automatically provisions a Python environment with the expected Python version. To set it up, run:

```sh
$ ./scripts/bootstrap
```

Or [install uv manually](https://docs.astral.sh/uv/getting-started/installation/) and run:

```sh
$ uv sync --all-extras
```

You can then run scripts using `uv run python script.py` or by manually activating the virtual environment:

```sh
# manually activate - https://docs.python.org/3/library/venv.html#how-venvs-work
$ source .venv/bin/activate

# now you can omit the `uv run` prefix
$ python script.py
```

### Without `uv`

If you don't want to install `uv`, you can use a standard `pip` setup instead. Make sure you have the Python version specified in `.python-version`, create a virtual environment with your preferred tool, and then install the dependencies:

```sh
$ pip install -r requirements-dev.lock
```
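
These steps can be sketched as a pair of shell functions that check the interpreter version before creating the environment. The names `version_matches` and `setup_with_pip` are hypothetical, and the sketch assumes that `.python-version` holds a single version string, that `python3` is your interpreter, and that you use the built-in `venv` module.

```sh
# Hypothetical helper: succeed if version $2 equals $1 or extends it
# with more components (so "3.1" does not match "3.12.1").
version_matches() {
  case "$2." in
    "$1".*) return 0 ;;
    *) return 1 ;;
  esac
}

# Hypothetical helper: check the version, create .venv, install dependencies.
# Assumes .python-version contains one version string such as X.Y or X.Y.Z.
setup_with_pip() {
  wanted=$(tr -d '[:space:]' < .python-version)
  actual=$(python3 -c 'import platform; print(platform.python_version())')
  if ! version_matches "$wanted" "$actual"; then
    echo "expected Python $wanted, found $actual" >&2
    return 1
  fi
  python3 -m venv .venv &&
    . .venv/bin/activate &&
    pip install -r requirements-dev.lock
}
```

Run `setup_with_pip` from the repository root. If `.python-version` pins a patch release, the check requires that exact release.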

## Modifying/Adding code

Most of the SDK is generated code. Manual changes persist between generations, but they may
cause merge conflicts with changes from the generator. The generator will never
modify the contents of the `src/anthropic/lib/` and `examples/` directories.
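
To see which of your changes could conflict with the generator, you can filter out those two directories. This is a minimal sketch: `outside_safe_dirs` is a hypothetical name, and it assumes that paths are relative to the repository root, one per line.

```sh
# Hypothetical helper: read paths on stdin and print only those outside
# the directories the generator never modifies.
outside_safe_dirs() {
  while IFS= read -r file; do
    case "$file" in
      src/anthropic/lib/* | examples/*) ;;  # never touched by the generator
      *) printf '%s\n' "$file" ;;           # may conflict with generated code
    esac
  done
}
```

For example, assuming your base branch is `main`, run `git diff --name-only main | outside_safe_dirs`. A listed file is not necessarily generated; it just isn't in a directory the generator is guaranteed to leave alone.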

## Adding and running examples

The generator does not modify files in the `examples/` directory, so you can freely edit them or add new ones.

```py
#!/usr/bin/env -S uv run python
# add an example to examples/<your-example>.py (the shebang must be the first line)

…
```

```sh
$ chmod +x examples/<your-example>.py
# run the example against your API
$ ./examples/<your-example>.py
```
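
Creating the file and making it executable can be combined into one step. This is a sketch using a hypothetical `new_example` function, assuming you run it from the repository root.

```sh
# Hypothetical helper: create examples/<name>.py with the shebang on line 1
# and mark it executable. Refuses to overwrite an existing file.
new_example() {
  file="examples/$1.py"
  if [ -e "$file" ]; then
    echo "$file already exists" >&2
    return 1
  fi
  printf '%s\n' '#!/usr/bin/env -S uv run python' > "$file" &&
    chmod +x "$file"
}
```

For example, `new_example my_demo` (a placeholder name) creates `examples/my_demo.py`, ready for you to add code below the shebang.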

## Using the repository from source

If you’d like to use the repository from source, you can either install from git or link to a cloned repository:

To install via git:

```sh
$ pip install git+ssh://git@github.com/anthropics/anthropic-sdk-python.git
```

Alternatively, you can build from source and install the wheel file. Building the package creates two files in the `dist/` directory: a `.tar.gz` containing the source files and a `.whl` that can be used to install the package efficiently.

To create a distributable version of the library, run:

```sh
$ uv build
# or, with the `build` package installed
$ python -m build
```

Then to install:

```sh
$ pip install ./path-to-wheel-file.whl
```
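
Because the wheel's file name includes the package version, it can be easier to look it up than to type it. This is a minimal sketch with a hypothetical `install_built_wheel` function, assuming a POSIX shell or Bash and that you run it from the directory containing `dist/`.

```sh
# Hypothetical helper: install the wheel from dist/, but only if there is
# exactly one, so a stale build is not picked up by accident.
install_built_wheel() {
  set -- dist/*.whl
  # With no match the glob stays literal, so also check that the file exists.
  if [ "$#" -ne 1 ] || [ ! -f "$1" ]; then
    echo "expected exactly one wheel in dist/" >&2
    return 1
  fi
  pip install "$1"
}
```

If the function reports more than one wheel, remove the older builds from `dist/` and try again.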

## Running tests

Most tests require a [mock server](https://github.com/dgellow/steady) set up against the OpenAPI spec. Start the mock server with the first command, then run the tests with the second:

```sh
$ ./scripts/mock
```

```sh
$ ./scripts/test
```
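
To run both from a single terminal, one option is to start the mock server in the background. This sketch assumes that `./scripts/mock` stays in the foreground and that a fixed delay is long enough for it to start; `test_with_mock`, `MOCK_WAIT`, and `mock.log` are hypothetical names.

```sh
# Hypothetical helper: start the mock server, run the tests, stop the server.
# Assumes ./scripts/mock blocks while it is serving requests.
test_with_mock() {
  ./scripts/mock > mock.log 2>&1 &
  mock_pid=$!
  sleep "${MOCK_WAIT:-5}"               # crude wait for startup, in seconds
  rc=0
  ./scripts/test "$@" || rc=$?          # remember the test exit code
  kill "$mock_pid" 2>/dev/null || true  # signals only the script's own process
  return "$rc"
}
```

The function returns the exit code of the test run. If the mock script spawns child processes, you may need to stop those separately.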

### Snapshots

Some tests use [inline-snapshot](https://15r10nk.github.io/inline-snapshot/latest/). To update the snapshots after making changes, rerun the tests with the `--inline-snapshot=fix` and `-n0` options:

```sh
$ ./scripts/test --inline-snapshot=fix -n0
```

> [!NOTE]
> `inline-snapshot` is incompatible with [pytest-xdist](https://github.com/pytest-dev/pytest-xdist), so you need to disable parallel execution (`-n0`) when using the `--inline-snapshot` option.

In addition, some tests capture snapshots of the HTTP requests they make.
To refresh these snapshots, run the tests with the `--http-record` flag:

```sh
$ ./scripts/test --inline-snapshot=fix --http-record -n0
```

> [!NOTE]
> Sometimes it makes sense to update only the inline snapshots (`--inline-snapshot=fix`) without refreshing the HTTP snapshots (`--http-record`).
> This is useful when the endpoint hasn't changed, but your code handles the response differently and the assertions need updating.
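
The two snapshot workflows differ only in `--http-record`, so they can be wrapped in one function that always disables parallel execution. This is a sketch: `update_snapshots` and its `http` argument are hypothetical, and it assumes `./scripts/test` accepts any extra arguments you pass along.

```sh
# Hypothetical helper: update inline snapshots, and also refresh the HTTP
# snapshots when the first argument is "http".
update_snapshots() {
  if [ "${1:-}" = "http" ]; then
    shift
    set -- --http-record "$@"
  fi
  # -n0 is always passed because inline-snapshot does not work with pytest-xdist.
  ./scripts/test --inline-snapshot=fix -n0 "$@"
}
```

Use `update_snapshots` when only the assertions need updating, and `update_snapshots http` when the HTTP snapshots need refreshing too.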

## Linting and formatting

This repository uses [ruff](https://github.com/astral-sh/ruff) to lint and format its code.

To lint:

```sh
$ ./scripts/lint
```

To format the code and apply ruff's automatic fixes:

```sh
$ ./scripts/format
```
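
Running the formatter first means the linter should report only the issues that need a manual fix. A minimal sketch, using a hypothetical `format_and_lint` function and assuming both scripts exit with a non-zero status on failure:

```sh
# Hypothetical helper: format first, then lint the result.
# && skips the lint step if formatting fails (assumes a non-zero exit code).
format_and_lint() {
  ./scripts/format && ./scripts/lint
}
```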

## Publishing and releases

Changes made to this repository via the automated release PR pipeline should publish to PyPI automatically. If
the changes aren't made through the automated pipeline, you may need to trigger a release manually with the GitHub workflow below.

### Publish with a GitHub workflow

You can release to package managers by using [the `Publish PyPI` GitHub action](https://www.github.com/anthropics/anthropic-sdk-python/actions/workflows/publish-pypi.yml). This requires an organization or repository secret to be set up.

Don't publish from your own machine, even if you have a `PYPI_TOKEN` set in your environment.
`bin/publish-pypi` is only for that workflow.

## License

By contributing to this repository, you agree that your contributions are licensed under the Apache License, Version 2.0 (see [LICENSE](LICENSE)).
