# Migration guide

To upgrade to version 2 of the SDK, follow the [migration guide](https://platform.claude.com/docs/en/api/migration-2026-10-21#python) in the Claude API docs.

The rest of this file covers the earlier upgrade from `0.x` to v1.

# Migrating to v1

- [Upgrading](#upgrading)
- [Environment requirements](#environment-requirements)
- [The SDK is built on `httpx2`](#the-sdk-is-built-on-httpx2)
- [`.with_raw_response` returns the new response classes](#with_raw_response-returns-the-new-response-classes)
- [Removed: the legacy Text Completions API](#removed-the-legacy-text-completions-api)
- [Removed: deprecated request parameters](#removed-deprecated-request-parameters)
- [Removed: deprecated type aliases and exports](#removed-deprecated-type-aliases-and-exports)
- [Removed: deprecated helper arguments and behaviour](#removed-deprecated-helper-arguments-and-behaviour)
- [Header names are matched case-insensitively](#header-names-are-matched-case-insensitively)
- [`bytes` header values no longer work](#bytes-header-values-no-longer-work)
- [Bedrock: a region is now required](#bedrock-a-region-is-now-required)
- [Bedrock: unknown streaming events are skipped](#bedrock-unknown-streaming-events-are-skipped)
- [Quick reference](#quick-reference)

## Upgrading

```sh
pip install --upgrade "anthropic>=1,<2"
```

If you use Claude Code, the fastest route through the rest of this guide is to let it do the edits:
run `/claude-api upgrade python` in your project and review the diff.

A type checker (`pyright` / `mypy`) will flag almost everything below as an error after upgrading, which makes
it a good checklist even if you don't normally run one.

## Environment requirements

The minimum supported Python version has increased from 3.9 to 3.10.

Nothing else about your environment needs to change. In particular, Pydantic v1 and v2 both remain supported.
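
If you deploy to several environments, a quick check can tell you which interpreters need upgrading first. This is a
minimal sketch; `supports_sdk_v1` is a hypothetical helper, not part of the SDK.

```python
import sys

MINIMUM_PYTHON = (3, 10)  # the minimum version for SDK v1


def supports_sdk_v1(major: int, minor: int) -> bool:
    """Hypothetical helper: is this Python version new enough for SDK v1?"""
    return (major, minor) >= MINIMUM_PYTHON


print(supports_sdk_v1(sys.version_info.major, sys.version_info.minor))
```

Compare integer tuples rather than strings or floats: `"3.10" < "3.9"` as strings, and `3.10 == 3.1` as floats.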

## The SDK is built on `httpx2`

The SDK's HTTP layer moved from `httpx`, which is no longer actively maintained, to [`httpx2`](https://github.com/pydantic/httpx2), an API-compatible fork maintained by the Pydantic team.

`httpx2` is a drop-in continuation of `httpx`: it has the same classes and behaviour, plus security fixes.
The switch only affects code that hands `httpx` objects **to** the SDK or inspects the ones it gets **back**.

If you only ever pass plain values (`timeout=30.0`, `max_retries=3`, …), there is _likely_ nothing for you to do.
The exception is tooling that hooks into `httpx` itself rather than your code, such as tracing / APM instrumentation
and HTTP mocking libraries. These still run but silently stop seeing the SDK's requests until you point them at `httpx2`;
see [Tracing, instrumentation and mocking libraries](#tracing-instrumentation-and-mocking-libraries) below.
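
To find the places in your own code that may be affected, you can list every import of the old package. A minimal
sketch using only the standard library; `httpx_import_lines` and `scan` are hypothetical helpers, not part of the SDK.

```python
import ast
from pathlib import Path


def httpx_import_lines(source: str) -> list[int]:
    """Hypothetical helper: line numbers that import the old `httpx` package."""
    lines = []
    for node in ast.walk(ast.parse(source)):
        if isinstance(node, ast.Import):
            names = [alias.name for alias in node.names]
        elif isinstance(node, ast.ImportFrom) and node.level == 0:
            names = [node.module or ""]
        else:
            continue
        # compare the top-level package, so `httpx2` is not reported
        if any(name.split(".")[0] == "httpx" for name in names):
            lines.append(node.lineno)
    return sorted(lines)


def scan(root: Path) -> None:
    """Hypothetical helper: print `path:line` for each match under `root`."""
    for path in sorted(root.rglob("*.py")):
        for line in httpx_import_lines(path.read_text(encoding="utf-8")):
            print(f"{path}:{line}")
```

Call `scan()` with your source directory. Parsing the source skips comments, strings and lines already migrated to
`import httpx2 as httpx`, but it does not see dynamic imports or what your dependencies import.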

### Custom HTTP clients, transports, timeouts and limits

Anything you construct from `httpx` and pass to the client must now come from `httpx2`. The simplest edit is
to alias the import; the SDK's own re-exports (`anthropic.Timeout`, `anthropic.DefaultHttpxClient`,
`anthropic.DefaultAsyncHttpxClient`, `anthropic.DefaultAioHttpClient`) already point at `httpx2` and keep working
unchanged.

```python
# Before
import httpx
from anthropic import Anthropic, DefaultHttpxClient

client = Anthropic(
    timeout=httpx.Timeout(60.0, connect=5.0),
    http_client=DefaultHttpxClient(
        proxy="http://my.proxy.example",
        transport=httpx.HTTPTransport(local_address="0.0.0.0"),
    ),
)

# After
import httpx2 as httpx  # or `import httpx2` and rename the references
from anthropic import Anthropic, DefaultHttpxClient

client = Anthropic(
    timeout=httpx.Timeout(60.0, connect=5.0),
    http_client=DefaultHttpxClient(
        proxy="http://my.proxy.example",
        transport=httpx.HTTPTransport(local_address="0.0.0.0"),
    ),
)
```

Passing an `httpx.Client` / `httpx.AsyncClient` (from the old package) as `http_client=` raises a `TypeError`
at construction time, so this cannot fail silently.

If you would rather not edit imports, or other code in your application still imports `httpx` and has to
share clients, transports or exception types with the SDK, call `httpx2.alias_httpx()` once at start-up instead.
It makes `import httpx` (and `import httpcore`) resolve to `httpx2` (and `httpcore2`) for the whole process. It must
run before anything imports `httpx` and raises a `RuntimeError` otherwise. It is meant for applications only:
a library should never call it on behalf of its users.

```python
# the very first lines of your entry point
import httpx2

httpx2.alias_httpx()

import httpx  # this is now the httpx2 module

assert httpx.Client is httpx2.Client
```

### Response and error objects

The objects the SDK returns are now `httpx2` types: `APIStatusError.response`, `APIConnectionError.request`,
`response.http_response` / `.headers` / `.url` on raw responses, and the `response=` argument your custom
`http_client` event hooks receive. They have exactly the same attributes as before; only `isinstance` checks and
type annotations that name `httpx.Response` / `httpx.Request` / `httpx.Headers` need to switch to `httpx2`.

```python
# Before
import anthropic
import httpx


def log_failure(err: anthropic.APIStatusError) -> None:
    response: httpx.Response = err.response
    print(response.status_code, response.headers.get("request-id"))


# After
import anthropic
import httpx2


def log_failure(err: anthropic.APIStatusError) -> None:
    response: httpx2.Response = err.response
    print(response.status_code, response.headers.get("request-id"))
```

### `aiohttp` support

`pip install "anthropic[aiohttp]"` and `http_client=DefaultAioHttpClient()` work as they did before.
However, the `aiohttp` extra no longer installs the `httpx_aiohttp` package, because that integration now ships inside the SDK.

### Tracing, instrumentation and mocking libraries

Some libraries observe or stub HTTP traffic by patching the `httpx` package, which the SDK no longer uses. Examples
include OpenTelemetry's `HTTPXClientInstrumentor`, Sentry's `httpx` integration,
[`respx`](https://lundberg.github.io/respx/), `pytest-httpx` and `vcrpy`. These libraries can stop seeing the SDK's
requests without raising an error, which makes the problem hard to spot. To fix all of them at once, run
`httpx2.alias_httpx()` before anything else imports `httpx`.

In an application, call it at the top of your entry point as shown above. Under pytest, an early plugin is the
least intrusive way to run it before `respx` / `pytest-httpx` and your test modules are imported:

```python
# tests/_alias_httpx.py
import httpx2

httpx2.alias_httpx()  # makes `import httpx` / `import httpcore` resolve to httpx2 / httpcore2
```

```toml
# pyproject.toml
[tool.pytest.ini_options]
addopts = "-p tests._alias_httpx"
pythonpath = ["."]
```
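
Since a missing alias fails silently, it can be worth guarding it with a test of its own. A minimal sketch; the file
and test names are hypothetical, and the check is the same `httpx.Client is httpx2.Client` identity used earlier in
this guide.

```python
# tests/test_alias_httpx.py (hypothetical file name)


def test_httpx_resolves_to_httpx2() -> None:
    # imported inside the test so a missing package fails this test rather than collection
    import httpx
    import httpx2

    assert httpx.Client is httpx2.Client, "httpx2.alias_httpx() has not run"
```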

### Removed old `httpx` re-exports

The top-level `anthropic.Transport` and `anthropic.ProxiesTypes` exports were unused aliases of `httpx` types and
are gone. Use `httpx2.BaseTransport`, `httpx2.AsyncBaseTransport` and `httpx2.Proxy` (or a proxy URL string) directly.

## `.with_raw_response` returns the new response classes

`.with_raw_response` used to return a `LegacyAPIResponse` class for both the sync and the async client. It now returns
the same `APIResponse` / `AsyncAPIResponse` classes that `.with_streaming_response` already used. Two things change:

**On the async client, reading the response is now async.** `parse()`, `read()`, `text()` and `json()` are
coroutines on `AsyncAPIResponse`.

```python
# Before
response = await client.messages.with_raw_response.create(...)
print(response.headers["request-id"])
message = response.parse()

# After
response = await client.messages.with_raw_response.create(...)
print(response.headers["request-id"])  # metadata is still plain attribute access
message = await response.parse()
```

**`.text` and `.content` are replaced by the `text()` and `read()` methods.** This applies to the sync client too.
The new classes also expose `json()` and the `iter_bytes()` / `iter_text()` / `iter_lines()` iterators directly;
previously these meant reaching for the underlying `response.http_response`.

| `LegacyAPIResponse` (before)                                                                      | `APIResponse` (sync, after)                                | `AsyncAPIResponse` (async, after)             |
| ------------------------------------------------------------------------------------------------- | ---------------------------------------------------------- | --------------------------------------------- |
| `response.parse()`                                                                                | `response.parse()`                                         | `await response.parse()`                      |
| `response.text`                                                                                   | `response.text()`                                          | `await response.text()`                       |
| `response.content`                                                                                | `response.read()`                                          | `await response.read()`                       |
| — (only `response.http_response.json()`)                                                          | `response.json()`                                          | `await response.json()`                       |
| — (only `response.http_response.iter_bytes()` …)                                                  | `response.iter_bytes()` / `.iter_text()` / `.iter_lines()` | `async for chunk in response.iter_bytes():` … |
| `.headers`, `.status_code`, `.url`, `.request_id`, `.retries_taken`, `.http_response`, `.elapsed` | unchanged                                                  | unchanged                                     |
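
If shared code has to accept sync raw responses from both `0.x` and v1 for a while, it can branch on the shape of the
object. A minimal sketch, assuming (as the table suggests) that the new class has no `content` attribute; the helpers
and the two stand-in responses are hypothetical.

```python
from types import SimpleNamespace
from typing import Any


def response_text(response: Any) -> str:
    """Hypothetical helper: body text of a sync raw response, old or new."""
    text = response.text
    return text() if callable(text) else text  # a method in v1, a plain string before


def response_bytes(response: Any) -> bytes:
    """Hypothetical helper: body bytes of a sync raw response, old or new."""
    if hasattr(response, "content"):  # assumption: only the legacy class has `.content`
        return response.content
    return response.read()


# hypothetical stand-ins for LegacyAPIResponse and APIResponse
legacy = SimpleNamespace(text="ok", content=b"ok")
current = SimpleNamespace(text=lambda: "ok", read=lambda: b"ok")

assert response_text(legacy) == response_text(current)
assert response_bytes(legacy) == response_bytes(current)
```

A leftover `response.text` is easy to miss at runtime: it evaluates to a method object, so printing or logging it
does not raise.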

## Removed: the legacy Text Completions API

`client.completions.create()` (the `/v1/complete` endpoint), its types (`Completion`,
`CompletionCreateParams`) and the `anthropic.HUMAN_PROMPT` / `anthropic.AI_PROMPT` prompt constants have been
removed. Every current model is served through the Messages API, which has been the recommended interface since
2023. If you still have code calling the legacy endpoint, see
[Using the Messages API](https://platform.claude.com/docs/en/build-with-claude/working-with-messages).
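
If you have stored prompts in the legacy format, most of the work is splitting them into turns. A minimal sketch,
assuming the constants had the values shown and that the markers never appear inside a turn's own text;
`prompt_to_messages` is a hypothetical helper, not part of the SDK.

```python
import re

# assumed values of the removed 0.x constants
HUMAN_PROMPT = "\n\nHuman:"
AI_PROMPT = "\n\nAssistant:"
ROLES = {HUMAN_PROMPT: "user", AI_PROMPT: "assistant"}


def prompt_to_messages(prompt: str) -> tuple[str, list[dict[str, str]]]:
    """Hypothetical helper: split a legacy prompt into (system text, messages)."""
    # the capturing group keeps the markers in the split result
    pattern = "(" + "|".join(re.escape(marker) for marker in ROLES) + ")"
    system, *rest = re.split(pattern, prompt)
    messages = [
        {"role": ROLES[marker], "content": text.strip()}
        for marker, text in zip(rest[::2], rest[1::2])
        if text.strip()  # drops empty turns, such as the trailing `Assistant:` marker
    ]
    return system.strip(), messages


system, messages = prompt_to_messages(f"{HUMAN_PROMPT} Hello{AI_PROMPT}")
print(messages)  # [{'role': 'user', 'content': 'Hello'}]
```

Pass the list as `messages=` to `client.messages.create()`, and any text before the first marker as `system=`.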

## Removed: deprecated request parameters

These parameters were deprecated by the API and are no longer accepted by the generated methods (passing them raises
a `TypeError`, and a type checker flags it). They are also gone from the per-request `params` of
`messages.batches.create()`, where a type checker flags the key but the SDK still forwards it at runtime:

| Method(s)                                                                                                                                                                                       | Removed parameter               | Use instead                                                                                                                                                                                                                                                                                                                                |
| ----------------------------------------------------------------------------------------------------------------------------------------------------------------------------------------------- | ------------------------------- | ------------------------------------------------------------------------------------------------------------------------------------------------------------------------------------------------------------------------------------------------------------------------------------------------------------------------------------------ |
| `messages.create()`, `messages.stream()`, `messages.parse()` and their `beta.messages` counterparts, `beta.messages.tool_runner()`, and the per-request `params` of `messages.batches.create()` | `temperature`, `top_p`, `top_k` | Remove them. Current models do not use these sampling parameters; for an older model that still does, pass them through `extra_body` (see below).                                                                                                                                                                                          |
| `beta.messages.create()`, `beta.messages.count_tokens()`, batch request params                                                                                                                  | `output_format`                 | `output_config={"format": {...}}` — see [structured outputs](https://platform.claude.com/docs/en/build-with-claude/structured-outputs). The `output_format=MyModel` argument of the `parse()` / `stream()` / `count_tokens()` / `tool_runner()` **helpers** still takes a type; those helpers no longer accept a schema dict there either. |

```python
# Before
client.beta.messages.create(
    ...,
    temperature=0.2,
    output_format={"type": "json_schema", "schema": Order.model_json_schema()},
)

# After
client.beta.messages.create(
    ...,
    output_config={"format": {"type": "json_schema", "schema": Order.model_json_schema()}},
)
# or let the helper build the schema and parse the result:
client.beta.messages.parse(..., output_format=Order)
```

The sampling parameters are only gone from the method signatures, not from the API: models that predate the
change still honour them. If you are pinned to such a model and really need a sampling setting, pass it through
`extra_body`, which is merged into the request JSON as-is (for `messages.batches.create()`, put the key straight into
the request's `params` dict):

```python
# Before
client.messages.create(..., model="claude-sonnet-4-6", temperature=0.2)

# After
client.messages.create(..., model="claude-sonnet-4-6", extra_body={"temperature": 0.2})
```
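
If your request arguments are assembled as a dict (from a config file, say), a type checker may not see the removed
keys, so the move can be done in one place instead. A minimal sketch; `move_sampling_to_extra_body` is a hypothetical
helper, and letting an existing `extra_body` entry win is an assumption.

```python
from typing import Any

SAMPLING_PARAMS = ("temperature", "top_p", "top_k")


def move_sampling_to_extra_body(kwargs: dict[str, Any]) -> dict[str, Any]:
    """Hypothetical helper: return a copy of `kwargs` with sampling settings under `extra_body`."""
    migrated = {key: value for key, value in kwargs.items() if key not in SAMPLING_PARAMS}
    sampling = {key: kwargs[key] for key in SAMPLING_PARAMS if key in kwargs}
    if sampling:
        # assumption: keys already present in `extra_body` take precedence
        migrated["extra_body"] = {**sampling, **(kwargs.get("extra_body") or {})}
    return migrated


print(move_sampling_to_extra_body({"model": "claude-sonnet-4-6", "temperature": 0.2}))
# {'model': 'claude-sonnet-4-6', 'extra_body': {'temperature': 0.2}}
```

Unpack the result into the call with `**`. Do not apply it to batch `params`, where the keys stay at the top level.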

The `output_format=` argument of `messages.parse()` / `stream()` / `count_tokens()` and `beta.messages.parse()` /
`stream()` / `tool_runner()` now only accepts a **type**. `messages.stream()`, `messages.count_tokens()` and
`beta.messages.stream()` used to accept a raw schema dict there too and forward it as `output_config.format`; that
form now raises a `TypeError`. The `DeprecationWarning` that `beta.messages.parse()` / `stream()` / `tool_runner()`
used to emit for the class form is gone, since that is now the only form they take. Pass schema dicts via
`output_config` and keep `output_format=` for classes:

```python
# Before
client.messages.count_tokens(..., output_format={"type": "json_schema", "schema": {...}})
client.messages.count_tokens(..., output_format=Order)

# After
client.messages.count_tokens(..., output_config={"format": {"type": "json_schema", "schema": {...}}})
client.messages.count_tokens(..., output_format=Order)  # unchanged
```
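
A wrapper of your own that accepts either form can route each one to the right argument. A minimal sketch, assuming
the caller does not also pass its own `output_config`; `structured_output_kwargs` and `Order` are hypothetical.

```python
from typing import Any, Union


def structured_output_kwargs(fmt: Union[type, dict[str, Any]]) -> dict[str, Any]:
    """Hypothetical helper: pick the argument that accepts `fmt`."""
    if isinstance(fmt, dict):
        return {"output_config": {"format": fmt}}  # schema dicts go through output_config
    return {"output_format": fmt}  # classes stay on output_format


class Order:  # hypothetical stand-in for your model class
    pass


print(list(structured_output_kwargs(Order)))  # ['output_format']
print(list(structured_output_kwargs({"type": "json_schema", "schema": {}})))  # ['output_config']
```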

## Removed: deprecated type aliases and exports

| Removed                                                                                                 | Replacement                                                                         |
| ------------------------------------------------------------------------------------------------------- | ----------------------------------------------------------------------------------- |
| `anthropic.types.beta.BetaBase64PDFBlockParam`                                                          | `anthropic.types.beta.BetaRequestDocumentBlockParam`                                |
| `anthropic.Transport`, `anthropic.ProxiesTypes` (and `anthropic._types.AsyncTransport` / `ProxiesDict`) | `httpx2.BaseTransport`, `httpx2.Proxy` (`httpx2.AsyncBaseTransport`)                |
| `anthropic.HUMAN_PROMPT`, `anthropic.AI_PROMPT`                                                         | none — see [the Text Completions section](#removed-the-legacy-text-completions-api) |
| `anthropic.lib.tools.agent_toolset.READ_MAX_BYTES`                                                      | `anthropic.lib.tools.agent_toolset.DEFAULT_MAX_FILE_BYTES`                          |
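
If you don't run a type checker, a plain text search covers most of these names. A minimal sketch;
`find_removed_names` is a hypothetical helper, and it matches text only, so expect hits in comments and strings.

```python
import re

# removed name -> replacement, taken from this guide
REMOVED_NAMES = {
    "BetaBase64PDFBlockParam": "BetaRequestDocumentBlockParam",
    "anthropic.Transport": "httpx2.BaseTransport",  # qualified, as `Transport` alone is too common
    "AsyncTransport": "httpx2.AsyncBaseTransport",
    "ProxiesTypes": "httpx2.Proxy",
    "HUMAN_PROMPT": "none (move to the Messages API)",
    "AI_PROMPT": "none (move to the Messages API)",
    "READ_MAX_BYTES": "DEFAULT_MAX_FILE_BYTES",
}


def find_removed_names(source: str) -> list[tuple[int, str, str]]:
    """Hypothetical helper: (line number, removed name, replacement) for each match."""
    return [
        (number, name, replacement)
        for number, line in enumerate(source.splitlines(), start=1)
        for name, replacement in REMOVED_NAMES.items()
        if re.search(rf"\b{re.escape(name)}\b", line)  # whole names only
    ]


print(find_removed_names("limit = agent_toolset.READ_MAX_BYTES"))
# [(1, 'READ_MAX_BYTES', 'DEFAULT_MAX_FILE_BYTES')]
```

The qualified pattern misses `from anthropic import Transport`, so check for that form separately.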

## Removed: deprecated helper arguments and behaviour

### `messages.parse(stream=True)`

`parse()` always performs a non-streaming request; the `stream` argument never worked and has been removed from
`messages.parse()` / `beta.messages.parse()`. Use the streaming helper, which supports the same structured
output types:

```python
# Before (which would crash)
client.messages.parse(..., output_format=Order, stream=True)

# After
with client.messages.stream(..., output_format=Order) as stream:
    for event in stream:
        ...
    order = stream.get_final_message().parsed_output
```

### `tool_runner(compaction_control=...)`

Client-side compaction in the tool runner (the `compaction_control=` argument and the `CompactionControl` dict)
has been removed in favour of server-side compaction, which summarises the conversation inside the API and saves
the extra client round-trip:

```python
# Before
runner = client.beta.messages.tool_runner(
    ...,
    compaction_control={"enabled": True, "context_token_threshold": 100_000},
)

# After
runner = client.beta.messages.tool_runner(
    ...,
    betas=["compact-2026-01-12"],
    context_management={
        "edits": [
            {"type": "compact_20260112", "trigger": {"type": "input_tokens", "value": 100_000}}
        ]
    },
)
```

The trigger threshold must be at least 50,000 tokens. See [compaction](https://platform.claude.com/docs/en/build-with-claude/compaction)
for the other options (`pause_after_compaction`, custom `instructions`).
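
An old `context_token_threshold` may sit below that minimum, so it is worth checking when you translate settings. A
minimal sketch that handles only the two keys shown in this section; `migrate_compaction_control` is a hypothetical
helper, not part of the SDK.

```python
from typing import Any

MIN_TRIGGER_TOKENS = 50_000


def migrate_compaction_control(control: dict[str, Any]) -> dict[str, Any]:
    """Hypothetical helper: turn a `compaction_control` dict into `tool_runner()` arguments."""
    if not control.get("enabled"):
        return {}  # compaction was off, so there is nothing to pass
    threshold = control["context_token_threshold"]  # assumption: the key is always set
    if threshold < MIN_TRIGGER_TOKENS:
        raise ValueError(f"trigger must be at least {MIN_TRIGGER_TOKENS} tokens, got {threshold}")
    trigger = {"type": "input_tokens", "value": threshold}
    return {
        "betas": ["compact-2026-01-12"],
        "context_management": {"edits": [{"type": "compact_20260112", "trigger": trigger}]},
    }
```

If you already pass `betas=` or `context_management=`, merge the values rather than unpacking the result next to
them, since Python rejects a keyword given twice.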

### Raw bytes as `body=` on `client.get/post/put/patch/delete`

The low-level request methods used to accept `bytes` for `body=` with a deprecation warning. `body=` is now always
JSON-serialised, and raw payloads go through `content=` (which also accepts iterators for streaming uploads):

```python
# Before
client.post("/v1/example", body=b"raw payload", cast_to=httpx.Response)

# After
client.post("/v1/example", content=b"raw payload", cast_to=httpx2.Response)
```
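
For a streaming upload, the iterator can be a generator that reads the payload in pieces. A minimal sketch for the
sync client; `iter_chunks` and its default chunk size are hypothetical, and `io.BytesIO` stands in for a file opened
in binary mode.

```python
import io
from collections.abc import Iterator
from typing import BinaryIO


def iter_chunks(file: BinaryIO, size: int = 64 * 1024) -> Iterator[bytes]:
    """Hypothetical helper: yield `file` in pieces of at most `size` bytes."""
    while chunk := file.read(size):  # an empty read means end of file
        yield chunk


print(list(iter_chunks(io.BytesIO(b"raw payload"), size=4)))  # [b'raw ', b'payl', b'oad']
```

Pass `iter_chunks(file)` as `content=`. A generator can only be consumed once, so build a fresh one for every request
you send.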

### `isinstance(stream, anthropic.Stream)` for message streams

`MessageStream` / `AsyncMessageStream` (what `client.messages.stream()` yields) stopped inheriting from
`Stream` / `AsyncStream` many releases ago; a compatibility shim kept `isinstance()` checks passing with a
`DeprecationWarning`. The shim is gone, so such checks now return `False`. Check for the concrete classes instead:

```python
# Before
from anthropic import Stream

if isinstance(obj, Stream):
    ...

# After
from anthropic.lib.streaming import MessageStream

if isinstance(obj, MessageStream):
    ...  # or `Stream` if you really mean a raw `create(stream=True)` stream
```

## Header names are matched case-insensitively

HTTP header names are case-insensitive, and the SDK now treats them that way everywhere it merges headers. An entry
in `default_headers`, `extra_headers`, `with_options(default_headers=...)` or the `ANTHROPIC_CUSTOM_HEADERS`
environment variable replaces a header of the same name, whatever its casing, instead of being sent alongside it.
This includes the headers the SDK sets itself, and `omit` removes a header by the same rule.

```python
from anthropic import Anthropic, omit

client = Anthropic(default_headers={"USER-AGENT": "my-app/1.0"})
client.messages.create(..., extra_headers={"X-Stainless-Timeout": omit})

# Before: sent `User-Agent: Anthropic/Python ...` and `USER-AGENT: my-app/1.0`, and still sent `x-stainless-timeout`
# After:  sends `USER-AGENT: my-app/1.0` and no `x-stainless-timeout` header
```

If you relied on two casings of a name producing two header lines, send one comma-joined value instead.
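
One way to build that value is to group by lower-cased name before handing the headers to the SDK. A minimal sketch,
assuming the header is defined as a comma-separated list; `join_header_casings` and `X-Trace-Tag` are hypothetical.

```python
from collections.abc import Iterable


def join_header_casings(pairs: Iterable[tuple[str, str]]) -> dict[str, str]:
    """Hypothetical helper: comma-join values whose names differ only by case."""
    first_casing: dict[str, str] = {}
    merged: dict[str, str] = {}
    for name, value in pairs:
        key = first_casing.setdefault(name.lower(), name)  # keep the first spelling seen
        merged[key] = f"{merged[key]}, {value}" if key in merged else value
    return merged


# `X-Trace-Tag` is a hypothetical header name
print(join_header_casings([("X-Trace-Tag", "a"), ("x-trace-tag", "b")]))  # {'X-Trace-Tag': 'a, b'}
```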

## `bytes` header values no longer work

You could previously pass `bytes` as header values even though the type annotations did not allow it. Doing so now raises an error:

```python
# Before (worked despite the type error)
client.messages.create(..., extra_headers={"X-Signature": signature_bytes})

# After
client.messages.create(..., extra_headers={"X-Signature": signature_bytes.decode()})
```
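
`.decode()` only works when the bytes already hold valid UTF-8 text. For a raw binary value such as a digest, encode
it as text first. A minimal sketch, assuming an HMAC-SHA256 signature sent as Base64; `signature_header` is a
hypothetical helper.

```python
import base64
import hashlib
import hmac


def signature_header(secret: bytes, payload: bytes) -> str:
    """Hypothetical helper: an HMAC-SHA256 signature as a `str` header value."""
    digest = hmac.new(secret, payload, hashlib.sha256).digest()  # 32 raw bytes, not text
    return base64.b64encode(digest).decode("ascii")  # Base64 output is always ASCII


extra_headers = {"X-Signature": signature_header(b"secret", b"payload")}
```

Encoding changes what is sent, so the receiving side has to expect the same encoding.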

## Bedrock: a region is now required

`AnthropicBedrock` / `AsyncAnthropicBedrock` used to log a warning and fall back to `us-east-1` when no
AWS region could be found. They now raise a `ValueError` at construction time instead.

The region is taken from the first of these sources that provides one:

- the `aws_region=` argument
- the `AWS_REGION` / `AWS_DEFAULT_REGION` environment variables
- the boto3 session configuration for the given `aws_profile` (previously the profile argument was ignored for region lookup)

```python
from anthropic import AnthropicBedrock

# Before: implicitly us-east-1 if nothing was configured
client = AnthropicBedrock()

# After
client = AnthropicBedrock(aws_region="us-east-1")  # or export AWS_REGION / configure your profile
```
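
The lookup order can be sketched as follows. This is not the SDK's implementation: `resolve_region` is a hypothetical
helper, `env_region` stands in for the value of the `AWS_REGION` / `AWS_DEFAULT_REGION` environment variables, and
`profile_region` stands in for the boto3 session lookup.

```python
from collections.abc import Callable
from typing import Optional


def resolve_region(
    aws_region: Optional[str],
    env_region: Optional[str],
    profile_region: Callable[[], Optional[str]],
) -> str:
    """Hypothetical helper: return the first region found, or raise."""
    region = (
        aws_region
        or env_region  # from AWS_REGION / AWS_DEFAULT_REGION
        or profile_region()  # only called when nothing above is set
    )
    if not region:
        raise ValueError("no AWS region configured")  # previously fell back to us-east-1
    return region


print(resolve_region(None, "eu-west-1", lambda: "us-west-2"))  # eu-west-1
```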

## Bedrock: unknown streaming events are skipped

The SDK used to yield every streaming event the Bedrock API returned. It now skips events it does not recognise.

The only event known to be affected is `amazon-bedrock-invocationMetrics`.

If you relied on this event, please open an issue to let us know.

## Quick reference

| You have…                                                                             | Do this                                                                           |
| ------------------------------------------------------------------------------------- | --------------------------------------------------------------------------------- |
| Python 3.9                                                                            | upgrade to Python ≥ 3.10                                                          |
| `import httpx` objects passed to / received from the SDK                              | `import httpx2 as httpx` (or rename); annotations `httpx.X` → `httpx2.X`          |
| `respx` / `pytest-httpx` / `vcrpy`, or OpenTelemetry / Sentry `httpx` instrumentation | run `httpx2.alias_httpx()` before anything imports `httpx`                        |
| `httpx_aiohttp` in your requirements                                                  | drop it; `anthropic[aiohttp]` is enough                                           |
| `await client.….with_raw_response.…()` then `.parse()` / `.text` / `.content`         | `await response.parse()` / `await response.text()` / `await response.read()`      |
| sync `.with_raw_response` then `.text` / `.content`                                   | `response.text()` / `response.read()`                                             |
| `client.completions.create()`, `HUMAN_PROMPT`, `AI_PROMPT`                            | move to `client.messages.create()`                                                |
| `temperature=` / `top_p=` / `top_k=` on message methods                               | remove; use `extra_body={"temperature": ...}` if an older model still needs it    |
| `output_format={...}` (a schema dict) on any message method or helper                 | `output_config={"format": {...}}`; helpers keep `output_format=Model` for a class |
| `BetaBase64PDFBlockParam`                                                             | `BetaRequestDocumentBlockParam`                                                   |
| `anthropic.Transport` / `ProxiesTypes` (or `anthropic._types.AsyncTransport`)         | `httpx2.BaseTransport` / `Proxy` / `AsyncBaseTransport`                           |
| `messages.parse(stream=True)`                                                         | `messages.stream(...)`                                                            |
| `tool_runner(compaction_control=...)`                                                 | server-side `context_management` compaction                                       |
| `client.post(..., body=b"...")`                                                       | `content=b"..."`                                                                  |
| `isinstance(x, Stream)` meant for message streams                                     | `isinstance(x, MessageStream)`                                                    |
| two casings of one header name across `default_headers` / `extra_headers`             | the later one now replaces the earlier; join the values yourself if you need both |
| `bytes` header values                                                                 | `.decode()` them — header values must be `str`                                    |
| `AnthropicBedrock()` with no region configured                                        | pass `aws_region=` or set `AWS_REGION`                                            |
| `agent_toolset.READ_MAX_BYTES`                                                        | `DEFAULT_MAX_FILE_BYTES`                                                          |
