# Anthropic SDK for Python

[![PyPI version](https://img.shields.io/pypi/v/anthropic.svg)](https://pypi.org/project/anthropic/)

The Anthropic SDK for Python provides access to the [Claude API](https://docs.anthropic.com/en/api/) from Python applications.

## Documentation

Full documentation is available at **[platform.claude.com/docs/en/api/sdks/python](https://platform.claude.com/docs/en/api/sdks/python)**.

## Installation

```sh
pip install anthropic
```

Upgrading from a `0.x` release? See the [v1 migration guide](MIGRATION.md).
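
To check whether the migration guide applies to your environment, you can inspect the installed version. This is a minimal sketch using only the standard library. It assumes the version string starts with a plain major number (such as `0.40.0` or `1.0.0`), and `is_pre_v1` is a hypothetical helper, not part of the SDK.

```python
from importlib.metadata import PackageNotFoundError, version


def is_pre_v1(release: str) -> bool:
    """Hypothetical helper: return True if `release` is a 0.x version string."""
    # Assumption: the version has the form "MAJOR.MINOR...".
    return release.split(".", 1)[0] == "0"


try:
    installed = version("anthropic")
except PackageNotFoundError:
    print("anthropic is not installed in this environment")
else:
    if is_pre_v1(installed):
        print(f"anthropic {installed} is a 0.x release; see MIGRATION.md before upgrading")
    else:
        print(f"anthropic {installed} is already on v1 or later")
```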

## Getting started

```python
import os

from anthropic import Anthropic

client = Anthropic(
    # The client reads ANTHROPIC_API_KEY by default, so this argument can be omitted
    api_key=os.environ.get("ANTHROPIC_API_KEY"),
)

# Send a single user message and wait for the complete response
message = client.messages.create(
    max_tokens=1024,  # Upper limit on the number of tokens to generate
    messages=[
        {
            "role": "user",
            "content": "Hello, Claude",
        }
    ],
    model="claude-opus-5-6",
)
print(message.content)
```
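
The example prints `message.content` as is. If you only want the reply text, one option is to join the text blocks. This is a minimal sketch, assuming `message.content` is a list of content blocks that each have a `type` attribute, with text blocks also carrying a `text` attribute. The `extract_text` helper and `sample_content` are hypothetical and let the snippet run without an API key.

```python
from types import SimpleNamespace


def extract_text(content) -> str:
    """Hypothetical helper: join the text blocks and skip all other block types."""
    # Assumption: every block has `type`, and text blocks also have `text`.
    return "".join(block.text for block in content if block.type == "text")


# Hypothetical stand-in for `message.content`, not a real API response.
sample_content = [
    SimpleNamespace(type="text", text="Hello! "),
    SimpleNamespace(type="tool_use"),  # Non-text block, ignored by the helper
    SimpleNamespace(type="text", text="How can I help?"),
]
print(extract_text(sample_content))  # Hello! How can I help?
```

With a real response, call `extract_text(message.content)` instead. Filtering on `type` avoids assuming that the first block is always text.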

## Requirements

Python 3.10 or later.

## Contributing

See [CONTRIBUTING.md](./CONTRIBUTING.md).

## License

This project is licensed under the Apache License, Version 2.0. See the [LICENSE](LICENSE) file for details. Versions released before the change from the MIT License, and third-party contributions merged before it, remain under the MIT License. See [LICENSE-MIT](LICENSE-MIT).
