# Review instructions

## Report these as Important, in addition to functional bugs

- A violation of this repository's `CLAUDE.md`. Quote the rule
- A new public name, parameter or option that the PR description does not list
- A new hand-written public name, parameter or option with a word in the wrong
  case, unless it overrides or implements an existing one, or matches the same
  option on another client. In PascalCase and camelCase:
  - An initialism must be in capitals (`APIKey`, `UserID`), unless it starts a
    camelCase name
  - A product name that isn't an initialism must keep its capitals (`GitLab`)
- A behavior change that still applies with the PR's feature switched off
- A client-side copy of validation that the API already performs
- A new runtime check that the code could go on without: either a check of an
  API response (including a model's tool input), or a type check of input the
  caller's types cover, even in a language that doesn't enforce them. A clearer
  error for a value that would fail anyway doesn't justify the check, and
  neither does being more idiomatic or more robust. This rule doesn't cover:
  - A null check on an optional value
  - A check on a value that decides a security or permission question
  - A tool runner parsing a model's tool input into the tool's declared type
  - A guard on reading into an error body that may not be an object, where that
    read would otherwise throw. The fields it reads must still pass through
    as-is
- Code that validates, reorders, defaults or drops part of a request the caller
  built
- Code that fails on an enum member, union variant or field this version does
  not know
- A fix made to only one copy of logic that exists more than once
- A behavior change with no test that fails before it and passes after
- A hand-written list of fields, variants or names that generated code also
  carries, where a missed member would cause a bug, with no tripwire test
- A comment that restates the code, or that runs past three lines on a symbol
  that is not public
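
The rule about members this version does not know can be sketched as follows.
The function `describe_stop` and its values are hypothetical and not taken from
this repository; the sketch only shows a lookup that lets an unknown member pass
through instead of failing on it.

```python
# Hypothetical labels for the members this version happens to know about.
STOP_LABELS = {"done": "finished", "limit": "hit the limit"}


def describe_stop(reason: str) -> str:
    """Return a label for `reason` (hypothetical helper)."""
    # The reportable form would be STOP_LABELS[reason], which raises KeyError
    # when the API starts sending a new member. Falling back to the raw value
    # keeps older clients working.
    return STOP_LABELS.get(reason, reason)
```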
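
A tripwire test for a hand-written list could look like this minimal sketch. It
assumes the generated code carries the members as a `Literal` type; `EventType`,
`HANDLED_EVENTS` and the member names are hypothetical.

```python
from typing import Literal, get_args

# Hypothetical stand-in for a type the generator writes.
EventType = Literal["start", "delta", "stop"]

# Hypothetical hand-written copy of the same members.
HANDLED_EVENTS = {"start", "delta", "stop"}


def test_handled_events_match_generated_type() -> None:
    # get_args returns the Literal's members, so this fails as soon as the
    # generated type gains or loses one that the hand-written set does not.
    assert HANDLED_EVENTS == set(get_args(EventType))
```

Comparing for equality rather than containment catches both a missed new member
and a stale one.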

## Don't report these

- A missing runtime check of an API response, a missing runtime type check of
  input the caller's types cover, or missing client-side validation. Don't
  suggest one as an idiom or for robustness. The exceptions are:
  - A value that decides a security or permission question
  - A read into an error body that may not be an object, where that read would
    otherwise throw. The fields it reads must still pass through as-is
- What an application can do to its own process, credentials or telemetry
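
The error-body exception can be sketched as follows. The function
`error_message` and the `message` field are hypothetical; the sketch assumes the
body is valid JSON that may decode to something other than an object.

```python
import json
from typing import Any


def error_message(raw: str) -> Any:
    """Read the `message` field of an error body (hypothetical helper)."""
    body = json.loads(raw)
    # This guard is the exception: a list or string body has no .get, so the
    # read below would otherwise throw.
    if not isinstance(body, dict):
        return body
    # The field passes through as-is, with no check that it is a string.
    return body.get("message")
```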

## This repository's own rules

The generator writes the rest of this file. Rules for reviewing this
repository's hand-written code go in this section, and a change anywhere else in
the file belongs in the generator.

### Report these as Important, in addition to functional bugs

- A new public method on `Messages` or `AsyncMessages` in
  `src/anthropic/resources/beta/messages/messages.py` that
  `src/anthropic/_cloud_clients/bedrock/_beta_messages.py` or
  `src/anthropic/_cloud_clients/vertex/_beta_messages.py` does not assign. An
  endpoint the platform does not serve may be left off
- A hand-written method that repeats a generated method's parameters, as
  `stream` and `parse` repeat `create`, with no `assert_signatures_in_sync` or
  `assert_overloads_in_sync` test
- Code that drops keys from tool input Claude wrote because the model it is
  parsed into does not declare them
- An `isinstance`, `None` or `callable` check for a case the value's type
  already rules out, where the diff widens the annotation or adds a
  `reportUnnecessaryIsInstance` or `reportUnnecessaryComparison` suppression to
  keep it, unless a wrong value would be a security problem
- A blocking subprocess, request-signing or credential-refresh call in an
  `async def`, outside `asyncify` (from `_utils`) or `anyio.to_thread.run_sync`
- A `TypeAlias`, plain assignment or empty `BaseModel` subclass that only
  renames an existing type, unless it keeps an old public name importable
- An error exported from `src/anthropic/tools/browser.py` or
  `src/anthropic/tools/computer.py` that is not specific to that toolset.
  `src/anthropic/tools/__init__.py` exports shared errors
- A `*Param(...)` constructor in a Markdown doc or `examples/`, where request
  params are dict literals
- Code that `./scripts/format` would change, such as missing blank lines between
  tests. CI does not check formatting
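
The Bedrock and Vertex rule can be pictured with this minimal sketch. It assumes
a platform class exposes a method by assigning it from the first-party class;
the class names, the `count` method and the `unassigned` helper are all
hypothetical.

```python
import inspect
from typing import AbstractSet, Set


class FirstPartyMessages:
    """Hypothetical stand-in for the first-party resource."""

    def create(self) -> str:
        return "created"

    def count(self) -> str:
        return "counted"


class PlatformMessages:
    """Hypothetical platform resource that assigns `create` but not `count`."""

    create = FirstPartyMessages.create


def unassigned(
    source: type, platform: type, unserved: AbstractSet[str] = frozenset()
) -> Set[str]:
    """Return public methods of `source` that `platform` lacks (hypothetical)."""
    public = {
        name
        for name, _ in inspect.getmembers(source, inspect.isfunction)
        if not name.startswith("_")
    }
    # Endpoints the platform does not serve may be left off.
    return {name for name in public if not hasattr(platform, name)} - set(unserved)
```

Here `count` is reportable unless the platform does not serve that endpoint.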
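
The drift that a signature-sync test guards against can be sketched as follows.
This is not the implementation of `assert_signatures_in_sync`: `missing_params`
is a hypothetical helper that compares parameter names only, and the parameter
lists on `create` and `stream` are made up for illustration.

```python
import inspect
from typing import AbstractSet, Any, Callable, Set


def missing_params(
    source: Callable[..., Any],
    copy: Callable[..., Any],
    exclude: AbstractSet[str] = frozenset(),
) -> Set[str]:
    """Return parameter names `source` has and `copy` lacks (hypothetical)."""
    source_names = set(inspect.signature(source).parameters)
    copy_names = set(inspect.signature(copy).parameters)
    return source_names - copy_names - set(exclude)


# Hypothetical generated method.
def create(*, model: str, max_tokens: int, stream: bool = False) -> None: ...


# Hypothetical hand-written method that has fallen behind: no `max_tokens`.
def stream(*, model: str) -> None: ...
```

A test asserting that `missing_params(create, stream, exclude={"stream"})` is
empty would fail here, which is the signal the rule asks for.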
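
The rule on blocking calls in an `async def` can be sketched as follows.
`refresh_credentials` and `get_token` are hypothetical. Code in this repository
should use `asyncify` or `anyio.to_thread.run_sync`.

```python
import time

import anyio.to_thread


def refresh_credentials(profile: str) -> str:
    """Hypothetical blocking call; the sleep stands in for network I/O."""
    time.sleep(0.01)
    return f"token-for-{profile}"


async def get_token(profile: str) -> str:
    # The reportable form would be `return refresh_credentials(profile)`, which
    # stalls the event loop until the call returns. Running it in a worker
    # thread lets other tasks proceed.
    return await anyio.to_thread.run_sync(refresh_credentials, profile)
```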

### Don't report these

- A platform client constructor argument left out of `copy()` when `__init__`
  uses it only to derive another argument, such as `base_url`
- `Args:` in an `__init__` docstring that repeats the async twin's `__init__`
- Keys a parsed model does not declare, which stay on the parsed object
- `from anthropic` in a docstring's example code
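
The `copy()` case can be sketched as follows. `PlatformClient`, the `region`
argument and the URL pattern are hypothetical; the sketch assumes `region` has
no use beyond deriving `base_url`.

```python
from typing import Optional


class PlatformClient:
    """Hypothetical client whose `region` only feeds `base_url`."""

    def __init__(self, region: str = "us", base_url: Optional[str] = None) -> None:
        # `region` is not stored; it only derives the default URL (assumed pattern).
        self.base_url = base_url or f"https://{region}.example.com"

    def copy(self) -> "PlatformClient":
        # Leaving out `region` loses nothing, because the derived `base_url`
        # is passed on.
        return PlatformClient(base_url=self.base_url)
```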
