# Browser toolset

`browser_toolset_20260801` is a *toolset*: one `tools[]` entry that declares a family of member tools (`navigate`, `screenshot`, `left_click`, …). Each call arrives as a `tool_use` block whose `name` is the member and whose `toolset_name` is `"browser"`.

The SDK ships no browser driver and no URL policy. It ships the abstract class a driver subclasses. Before a call reaches the driver, the SDK runs your `url_policy` (on `navigate`), your `file_policy` (on `file_upload`) and then your `confirm` (on every call). An example driver for the Chrome DevTools Protocol is in [claude-quickstarts](https://github.com/anthropics/claude-quickstarts).

## Quick start

```py
from anthropic import Anthropic
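from my_browser import MyBrowser, example_policy  # your driver and your URL policy, both shown below
from my_browser import make_backend  # hypothetical: however you build the client that reaches your browser

backend = make_backend()
with MyBrowser(backend, url_policy=example_policy(["example.com", "iana.org"])) as browser: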
    runner = Anthropic().beta.messages.tool_runner(
        model="claude-sonnet-5-6",
        max_tokens=1024,
        tools=[browser],
        messages=[{"role": "user", "content": "Open example.com and tell me the page heading."}],
    )
    for message in runner:
        print(message)
```

- You close the browser. The runner ([tools.md](tools.md#tool-runner)) never does, so one instance can serve several runs.
- The runner runs a turn's browser actions in order and stops at the first one that fails or is refused. Other tools in the turn still run.
- Before you deploy a driver, read [Running a browser toolset safely](#running-a-browser-toolset-safely).

Without the runner, pass `browser` in the `tools` of `client.beta.messages.create()`, then answer each browser `tool_use` block in the reply (`message` below) with `browser.tool_result(tool_use)`. A refusal or failure comes back as an `is_error` result. After one, your loop must not run the turn's later browser actions:

```py
from anthropic.types.beta import BetaToolResultBlockParam

uses = [b for b in message.content if b.type == "tool_use" and b.toolset_name == browser.toolset_name]
results: list[BetaToolResultBlockParam] = []
for use in uses:
    if results and results[-1].get("is_error"):  # a skipped tool_use still needs a result
        results.append({
            "type": "tool_result", "tool_use_id": use.id, "toolset_name": use.toolset_name, "is_error": True,
            "content": "Not executed: an earlier action in this turn failed.",
        })
    else:
        results.append(browser.tool_result(use))
```

## Implement a driver

```py
from anthropic.tools.browser import (
    BetaAbstractBrowserToolset20260801, BetaBrowserNavigateResult, BetaBrowserState,
    BetaScreenshotResult, BetaToolsetCallContext,
)
from anthropic.types.beta import BetaBrowserLeftClickInput, BetaBrowserNavigateInput, BetaBrowserScreenshotInput

class MyBrowser(BetaAbstractBrowserToolset20260801):
    def __init__(self, backend, **options):
        super().__init__(**options)
        self.backend = backend  # whatever reaches your browser: a DevTools client, a hosted browser's API

    def _browser_state(self, context: BetaToolsetCallContext) -> BetaBrowserState:
        return BetaBrowserState(
            tabs=[{"tab_id": t.id, "title": t.title, "url": t.url, "active": t.active} for t in self.backend.tabs()],
            state_changes=self.backend.drain_changes(),
        )

    def navigate(self, context: BetaToolsetCallContext, input: BetaBrowserNavigateInput) -> BetaBrowserNavigateResult:
        page = self.backend.goto(input.url, input.tab_id)  # as the model wrote it: see Addresses
        return BetaBrowserNavigateResult(url=page.url, status=page.status, title=page.title)

    def screenshot(self, context: BetaToolsetCallContext, input: BetaBrowserScreenshotInput) -> BetaScreenshotResult:
        return BetaScreenshotResult(data=self.backend.png_base64(input.tab_id))

    def left_click(self, context: BetaToolsetCallContext, input: BetaBrowserLeftClickInput) -> None:
        self.backend.click(input.target, input.tab_id)

    def close(self) -> None:
        super().close()  # first: it waits for calls in flight
        self.backend.close()
```

Override the members your backend supports. A member you don't override is sent to the API as `enabled: false`. `input` is the parsed `BetaBrowser<Member>Input`, and its docstring is the member's contract. For `AsyncAnthropic`, subclass `BetaAsyncAbstractBrowserToolset20260801`, whose members, `_browser_state` and `close` are `async def`. Import the names in this guide from `anthropic.tools.browser`, the errors from `anthropic.tools`, and the generated inputs, blocks and `*Param` types from `anthropic.types.beta`.

Members: `navigate`, `list_tabs`, `new_tab`, `switch_tab`, `close_tab`, `read_page`, `get_page_text`, `read_console`, `read_network`, `find`, `form_input`, `file_upload`, `scroll_to`, `screenshot`, `zoom`, `left_click`, `right_click`, `middle_click`, `double_click`, `triple_click`, `hover`, `left_click_drag`, `left_mouse_down`, `left_mouse_up`, `mouse_move`, `scroll`, `type`, `key`, `hold_key`, `wait`, `javascript_exec`.

- **State.** Every driver implements `_browser_state(context)`, its report of the browser. The SDK calls it after every call, failed and refused ones included. Return every open tab and drain your state changes: tabs opened and downloads (the generated `BetaBrowserStateChange*Param` types), and a `BetaDialogDismissed(kind=..., message=...)` for every native dialog you dismiss, since no member answers a dialog. Catch failures inside it: an exception from it stops the run.
- **Tabs.** Mark exactly one tab `active`, truthfully, and honor `tab_id` in every member that takes one: `confirm` is shown the tab URL from your last report, not from the browser. After `new_tab`, the new tab must be the only active one, or the call fails.
- **Results.** Each member's signature in the base class gives its return type. A returned string is text for the model: an action such as a click returns at most one line. The SDK sends the text of a reading member such as `get_page_text` uncut, so bound its length. The model does not see what `new_tab`, `switch_tab` and `list_tabs` return: it reads the `browser_state` block instead.
- **Addresses.** `navigate` receives `input.url` as the model wrote it, or the word `back`, `forward` or `reload`. Read the address the way your `url_policy` does: add `https://` when it has no scheme, and refuse every other scheme you don't mean to open, such as `javascript:`, `view-source:`, `data:` and `file:`.
- **Coordinates.** Coordinates are viewport pixels, in the frame of a full-viewport screenshot. Capture the viewport, not the full page, at device scale factor 1, or scale the coordinates yourself. The SDK never resizes an image, and the API rejects one over [the model's image limits](https://platform.claude.com/docs/en/agents-and-tools/tool-use/computer-use-tool#handle-coordinate-scaling-for-higher-resolutions).
- **Input values.** The SDK checks the types in `input`, not the values. Raise `ToolError` for a `wait` or `hold_key` `duration` longer than you support.
- **Errors.** When a member raises `ToolError` or any other exception, the model reads its text, unredacted, and the run continues. Keep paths and URLs out of that text: use fixed phrases, never `str(exc)`. The same applies to `download_failed.error`. A `ToolsetUsageError`, which signals a mistake in your code or options, propagates and stops the run.
- **Try it without the API.** Pass a hand-built `BetaToolUseBlock` to `tool_result()`, which runs the policies and `confirm` too: `browser.tool_result(BetaToolUseBlock(type="tool_use", id="toolu_1", toolset_name="browser", name="navigate", input={"url": "example.com"}))`.
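The address, coordinate, input, result and error rules can be sketched as small helpers that a driver's members call. The helper names and both limits are hypothetical, and `ToolError` is a local stand-in so the sketch runs without the SDK.

```py
import logging
import re
from contextlib import contextmanager

log = logging.getLogger(__name__)

class ToolError(Exception):
    """Stand-in so this sketch runs alone: a driver imports ToolError from anthropic.tools."""

HISTORY_WORDS = {"back", "forward", "reload"}
MAX_DURATION = 30  # assumption: the longest wait or hold_key duration your backend supports
MAX_TEXT_CHARS = 20_000  # assumption: your bound on the text of a reading member

def read_address(url: str) -> str:
    """Hypothetical helper: return a history word unchanged, or the http(s) address to open."""
    if url in HISTORY_WORDS:
        return url
    if re.search(r"[\s\x00-\x1f\x7f]", url):
        raise ToolError("blocked: the address contains whitespace or a control character")
    scheme = re.match(r"([a-z][a-z0-9+.-]*):", url, re.I)
    if scheme is None:
        return f"https://{url}"  # no scheme: read it as https, as the URL policy should
    if scheme.group(1).lower() not in ("http", "https"):
        raise ToolError("blocked: only http and https addresses are opened")
    return url

def to_viewport(x: float, y: float, scale: float) -> tuple[float, float]:
    """Hypothetical helper: map pixels of a screenshot taken at device scale factor `scale` to the viewport."""
    return x / scale, y / scale

def check_duration(duration: float) -> None:
    """Hypothetical helper: the SDK checks the type, so the driver checks the range."""
    if not 0 <= duration <= MAX_DURATION:
        raise ToolError(f"duration must be between 0 and {MAX_DURATION}")

def bound_text(text: str) -> str:
    """Hypothetical helper: cut long page text and tell the model it was cut."""
    if len(text) <= MAX_TEXT_CHARS:
        return text
    return text[:MAX_TEXT_CHARS] + "\n[text truncated]"

@contextmanager
def fixed_error(phrase: str):
    """Hypothetical helper: log a backend failure locally and show the model only `phrase`."""
    try:
        yield
    except ToolError:
        raise  # already worded for the model
    except Exception:
        log.exception("backend call failed")
        raise ToolError(phrase) from None
```

Wrap only the backend call, as in `with fixed_error("the page did not load"): page = self.backend.goto(...)`, so the wrapper cannot swallow an SDK error that should stop the run.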

## Options

To change an option, build a new toolset and a new runner. An exception from `url_policy`, `file_policy` or `confirm` refuses the call.

| option | what it is | left unset |
|---|---|---|
| `configs` | `{"<member>": {"enabled": bool}}`, which turns a member on or off | `file_upload`, `read_console`, `read_network` and `javascript_exec` stay off |
| `url_policy` | `(context, url) -> None`, your check on the address of each `navigate` | `navigate` is not checked |
| `file_policy` | a `BetaFilePolicy`, such as `BetaLocalFilePolicy` | uploads are refused, and download paths stay hidden |
| `confirm` | `(context) -> bool`, asked before every call | nothing is asked |
| `tool_configs` | other fields of the `tools[]` entry, such as `{"cache_control": {"type": "ephemeral"}}` | none are sent |
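A minimal sketch of the two dict-valued options. Which members to toggle is an assumption for illustration, and turning `read_console` on assumes the driver also implements it.

```py
options = {
    "configs": {
        "read_console": {"enabled": True},  # off when unset; assumes the driver overrides read_console
        "left_click": {"enabled": False},  # assumption: this task should read pages, not click them
    },
    "tool_configs": {"cache_control": {"type": "ephemeral"}},  # extra fields of the tools[] entry
}
```

Pass them when you build the toolset, as in `MyBrowser(backend, **options)`.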

**Approval.** Only `True` from `confirm(context)` approves: any other answer refuses the call (raise `ToolError` to word the refusal). Return `True` for the members you don't gate. `javascript_exec` and `file_upload` cannot be enabled without a `confirm`.

`context.tab_url` is the target tab's URL in the driver's last report. The page may have moved since, and the approved call runs wherever the tab is by then. `None` (the first call, a tab the report does not list) means the page is unknown, not that the tab is empty. If you remember approvals per site, ask again whenever the URL is missing or has no host (`about:blank`, a browser error page).
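One way to remember approvals per site, as a sketch. `site_of`, `SiteApprovals` and the `ask` callback are hypothetical, and keying on the member plus the host name is an assumption about what one approval should cover.

```py
from typing import Callable, Optional
from urllib.parse import urlsplit

def site_of(tab_url: Optional[str]) -> Optional[str]:
    """Hypothetical helper: the host of an http(s) page, or None when the page is unknown."""
    if not tab_url:
        return None
    try:
        parts = urlsplit(tab_url)
    except ValueError:
        return None
    if parts.scheme not in ("http", "https"):
        return None  # about:blank, or an error page such as chrome-error://chromewebdata/
    return parts.hostname or None

class SiteApprovals:
    """Hypothetical memory of (member, host) pairs a person has approved."""

    def __init__(self) -> None:
        self._approved: set[tuple[str, str]] = set()

    def approve(self, member: str, tab_url: Optional[str], ask: Callable[[], bool]) -> bool:
        site = site_of(tab_url)
        if site is not None and (member, site) in self._approved:
            return True
        if ask() is not True:
            return False  # refusals are not remembered
        if site is not None:
            self._approved.add((member, site))  # an unknown page is never remembered
        return True
```

A remembered approval skips showing the input, so it suits members such as clicks better than `javascript_exec` or `file_upload`.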

Show the approver the member, the page and the input, with every invisible character escaped (in `tab_url` too): the model may be relaying page content, and what the approver reads must be what runs.

```py
import json
from anthropic.tools.browser import BetaConfirmContext

def confirm(context: BetaConfirmContext) -> bool:
    if context.member not in {"javascript_exec", "file_upload"}:
        return True
    # json.dumps escapes every non-ASCII and control character; ask_user is how you ask a person
    page = json.dumps(context.tab_url) if context.tab_url else "an unknown page"
    return ask_user(f"Allow {context.member} on {page}?\n{json.dumps(context.input.to_dict(), indent=2)}")
```

**Hooks.** Override `execute(context, name, input)` and call `super().execute(...)` to run code around every call, or skip `super()` to forward every call to a remote browser. It runs after the policies and `confirm`, so nothing checks an input you change there. Overriding `execute` marks every member as served, so the model is offered every member that is on by default: turn off the ones you don't serve in `configs`.
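A minimal sketch of a timing hook that also turns off every member the driver does not serve. `TimedBrowser` and `SERVED` are hypothetical, and `MyBrowser` is reduced to a stand-in so the sketch runs without the SDK.

```py
import logging
import time

log = logging.getLogger(__name__)

MEMBERS = """navigate list_tabs new_tab switch_tab close_tab read_page get_page_text read_console
read_network find form_input file_upload scroll_to screenshot zoom left_click right_click middle_click
double_click triple_click hover left_click_drag left_mouse_down left_mouse_up mouse_move scroll type key
hold_key wait javascript_exec""".split()
SERVED = {"navigate", "screenshot", "left_click"}  # assumption: the members your driver overrides

class MyBrowser:
    """Stand-in for your driver: it keeps the options and echoes the member name."""

    def __init__(self, backend, **options):
        self.backend, self.options = backend, options

    def execute(self, context, name, input):
        return name

class TimedBrowser(MyBrowser):
    """Hypothetical driver that logs how long each call takes."""

    def __init__(self, backend, **options):
        # Overriding execute marks every member as served, so switch the unserved ones off.
        off = {member: {"enabled": False} for member in MEMBERS if member not in SERVED}
        options["configs"] = {**options.get("configs", {}), **off}
        super().__init__(backend, **options)

    def execute(self, context, name, input):
        start = time.monotonic()
        try:
            return super().execute(context, name, input)  # input is passed on unchanged
        finally:
            log.info("%s took %.3fs", name, time.monotonic() - start)
```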

## Running a browser toolset safely

The pages the model visits steer its actions: a page can try to point the browser at internal services, pull files off the host or trigger consequential actions. Do all of this before you run a driver against anything but a throwaway profile.

1. **Pass a `url_policy`.** Left unset, `navigate` is not checked. See [URL policy](#url-policy).
2. **Intercept requests in the driver.** The policy sees only the address the model asks for: not a redirect, a subresource or a navigation a page starts. The toolset does not expose the policy, so keep it (`self._policy = options.get("url_policy")`) and call it from your request handler as `self._policy(BetaURLContext(), url)`. An async policy refuses nothing unless you await it. Abort the request on any exception, and report a page-started navigation you refuse as a `BetaNavigationRefused()` state change.
3. **Put egress rules on the browser's container.** Allow only the hosts the task needs. This is the backstop: interception does not see every request. An open DevTools port is unauthenticated full control of the browser and bypasses the policies and `confirm`, so let only the model loop's host reach it.
4. **Pass a `file_policy`, or leave `file_upload` off.** `file_upload` lets the page the model is browsing read files from the browser host. See [File policy](#file-policy).
5. **Gate consequential members with `confirm`.** It sees the member, its input and the tab's URL, not what a click does. Ask a person for `javascript_exec` and `file_upload` everywhere, and for clicks, `type`, `key` and `form_input` on sites where purchases, messages or accepting terms can happen.
6. **Isolate the browser.** Run it in one container or VM per session, with a fresh profile, no credentials, no mounts beyond the upload roots and the download directory, and no filesystem shared with other tools the model can call. Keep the model loop, the toolset and the API key outside it.
7. **Treat everything a page returns as untrusted.** That includes titles, URLs, file names and downloaded files: never execute, store as trusted or forward them unchecked. URLs reach the model and `confirm` unredacted, with any credentials and `data:` bodies.
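The interception in step 2 can be sketched as a gate that your request handler asks before it lets a request through. `RequestGate` and its methods are hypothetical, the two `Beta…` classes are stand-ins for the SDK's, and the sketch assumes a synchronous handler that may run on another thread.

```py
import inspect
import threading

class BetaURLContext:
    """Stand-in: a driver imports this from anthropic.tools.browser."""

class BetaNavigationRefused:
    """Stand-in: a driver imports this from anthropic.tools.browser."""

class RequestGate:
    """Hypothetical helper: applies the url_policy to requests the model did not ask for."""

    def __init__(self, policy) -> None:
        self._policy = policy  # options.get("url_policy"), kept by the driver
        self._changes: list = []
        self._lock = threading.Lock()

    def allow(self, url: str, page_started_navigation: bool) -> bool:
        """True to continue the request, False to abort it."""
        if self._policy is None:
            return True
        try:
            verdict = self._policy(BetaURLContext(), url)
            if inspect.iscoroutine(verdict):
                verdict.close()  # a sync handler cannot await it, so it counts as a refusal
            allowed = verdict is None  # only None allows
        except Exception:
            allowed = False  # abort on any exception, not only ToolError
        if not allowed and page_started_navigation:
            with self._lock:
                self._changes.append(BetaNavigationRefused())
        return allowed

    def drain(self) -> list:
        """Return the pending state changes once, for _browser_state to report."""
        with self._lock:
            changes, self._changes = self._changes, []
        return changes
```

The gate fails closed: a policy that raises, returns a value or cannot be awaited aborts the request.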

**Hosted browsers.** Egress rules and isolation (3, 6) are the provider's, so a request your interception misses can reach whatever the provider's network can. A hosted browser cannot mount your upload roots: refuse path uploads and use `document_ids`, or check paths where the browser runs.

### URL policy

`url_policy(context, url)` returns `None` to allow and raises `ToolError` to refuse. `url` is the string exactly as the model wrote it: not trimmed, not normalized, no scheme added. `back`, `forward` and `reload` are not put to the policy.

```py
import re
from urllib.parse import urlsplit
from anthropic.tools import ToolError
from anthropic.tools.browser import BetaURLContext, BetaURLPolicy

def example_policy(allowed_hosts: list[str]) -> BetaURLPolicy:
    """An example, not a production policy: http(s) pages on the allowed hosts or their subdomains."""
    hosts = [host for host in (entry.strip().lower().rstrip(".") for entry in allowed_hosts) if host]

    def policy(_context: BetaURLContext, url: str) -> None:
        # A browser, or a strip() in your driver, drops these before the scheme is read: " file:x@example.com"
        # would pass below as a page on example.com, then open as a file: address.
        if re.search(r"[\s\x00-\x1f\x7f]", url):
            raise ToolError("blocked: the address contains whitespace or a control character")
        # Judge what the browser will open: no scheme means https://, and a backslash reads as a slash.
        with_scheme = url if re.match(r"[a-z][a-z0-9+.-]*:", url, re.I) else f"https://{url}"
        parts = urlsplit(with_scheme.replace("\\", "/"))  # a parse error raises, which also refuses
        host = (parts.hostname or "").lower()
        if parts.scheme not in ("http", "https") or not any(host == h or host.endswith("." + h) for h in hosts):
            raise ToolError(f"blocked: {url} is not on an allowed host")

    return policy
```

A production policy needs more: parse the address the way a browser reads it, and account for the many spellings of one host or IP address. The example also reads the `localhost:` of a bare `localhost:3000` as a scheme, so it refuses that address.
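To show what "many spellings" means for IPv4, this sketch follows the number rules of the WHATWG URL Standard's IPv4 parser: decimal, octal or hex parts, with the last part filling the remaining bytes. `parse_ipv4_host` is a hypothetical helper, and it leaves out percent-decoding, IDNA, IPv6 and DNS.

```py
import re
from ipaddress import IPv4Address
from typing import Optional

def parse_ipv4_host(host: str) -> Optional[IPv4Address]:
    """Hypothetical helper: the address a numeric host names, or None if it is not valid IPv4."""
    parts = host.split(".")
    if len(parts) > 1 and parts[-1] == "":
        parts.pop()  # one trailing dot is allowed
    if len(parts) > 4:
        return None
    numbers = []
    for part in parts:
        if re.fullmatch(r"0[xX][0-9a-fA-F]*", part):
            numbers.append(int(part[2:] or "0", 16))  # hex
        elif re.fullmatch(r"0[0-7]+", part):
            numbers.append(int(part, 8))  # octal
        elif re.fullmatch(r"0|[1-9][0-9]*", part):
            numbers.append(int(part))  # decimal
        else:
            return None
    *head, last = numbers
    # Each leading part is one byte; the last part fills the bytes that remain.
    if any(n > 255 for n in head) or last >= 256 ** (5 - len(numbers)):
        return None
    return IPv4Address(last + sum(n << (8 * (3 - i)) for i, n in enumerate(head)))

for spelling in ("127.0.0.1", "127.1", "2130706433", "0x7f.0.0.1", "0177.0.0.1"):
    print(parse_ipv4_host(spelling))  # prints 127.0.0.1 for each spelling
```

An allowlist of host names refuses these spellings by default. A denylist that compares strings misses them unless it normalizes first.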

### File policy

`BetaLocalFilePolicy` is the `file_policy` the SDK ships. It judges paths on the machine that runs the SDK, so mount the upload roots at the same path in the browser's container. To write your own, implement `BetaFilePolicy` and build on `beta_check_upload_path(path, roots)`.

```py
from anthropic.tools.browser import BetaLocalFilePolicy

browser = MyBrowser(
    backend,
    configs={"file_upload": {"enabled": True}},  # MyBrowser must also implement file_upload
    confirm=confirm,
    file_policy=BetaLocalFilePolicy(
        upload_roots=["/task/uploads"],
        upload_document_ids=["file_011CNha8iCJcU1wXNR6q4V8w"],  # Files API documents the model may attach
        download_dir="/task/downloads",
    ),
)
```

- Create the upload roots first: a missing root grants nothing. A file must exist to be uploaded, and a symlink below a root must be relative and stay in that root. Let nothing the model can reach write to the roots: the check runs once, before the driver opens the file, so a file swapped in afterwards is not checked.
- Point the driver at one dedicated download directory, outside every upload root and out of reach of the model's other tools. `download_dir` does not move downloads: it bounds the paths the model may see, and only with `expose_download_paths=True`.
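A minimal startup sketch for both rules: it rejects a download directory inside an upload root, then creates the directories. `prepare_directories` is a hypothetical helper. It does not set permissions or check what the model's other tools can reach.

```py
from pathlib import Path

def prepare_directories(upload_roots: list[str], download_dir: str) -> None:
    """Hypothetical helper: call it before you build the file policy."""
    downloads = Path(download_dir).resolve()  # resolve() follows symlinks, so aliases compare equal
    roots = [Path(root).resolve() for root in upload_roots]
    for root in roots:
        if downloads == root or root in downloads.parents:
            # A download there could be uploaded to the next page the model visits.
            raise ValueError("download_dir must be outside every upload root")
    for directory in (*roots, downloads):
        directory.mkdir(parents=True, exist_ok=True)  # a missing root grants nothing
```

For the policy in this section, that is `prepare_directories(["/task/uploads"], "/task/downloads")`.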
