# Computer toolset

`computer_toolset_20260801` is one `tools[]` entry that gives the model a family of desktop tools (`screenshot`, `left_click`, `type`, …), which the SDK's identifiers call *members*. The SDK ships no desktop driver: you subclass `BetaAbstractComputerToolset20260801` and implement the tools your backend supports.

## Quick start

```py
from anthropic import Anthropic
from my_desktop import MyDesktop, confirm  # both shown below

# `backend` is your own connection to the desktop; the SDK does not provide it
with MyDesktop(backend, confirm=confirm) as desktop:
    runner = Anthropic().beta.messages.tool_runner(
        model="claude-sonnet-5-6",
        max_tokens=1024,
        tools=[desktop],
        messages=[{"role": "user", "content": "Open the calculator and compute 17 * 23."}],
    )
    for message in runner:
        print(message)
```

- You close the desktop. The runner ([tools.md](tools.md#tool-runner)) never does.
- The runner runs a turn's computer actions in order and stops at the first one that fails or is refused. Other tools in the turn still run.

Without the runner, pass `desktop` in the `tools` of `client.beta.messages.create()` and answer each computer `tool_use` in the reply (`message` below) with `desktop.tool_result(tool_use)`. A refusal or failure comes back as an `is_error` result, and your loop must not run the turn's later computer actions:

```py
from anthropic.types.beta import BetaToolResultBlockParam

uses = [b for b in message.content if b.type == "tool_use" and b.toolset_name == desktop.toolset_name]
results: list[BetaToolResultBlockParam] = []
for use in uses:
    if results and results[-1].get("is_error"):  # a skipped tool_use still needs a result
        results.append({
            "type": "tool_result", "tool_use_id": use.id, "toolset_name": use.toolset_name, "is_error": True,
            "content": "Not executed: an earlier computer action in this turn failed.",
        })
    else:
        results.append(desktop.tool_result(use))
```
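
The loop above sees only computer calls, so `results[-1]` is always a computer result. A turn that mixes computer calls with other tools needs its own failure flag. Here is a minimal sketch. `answer_turn` and `run_other` are hypothetical names, and `run_computer` is where `desktop.tool_result` would go:

```py
NOT_EXECUTED = "Not executed: an earlier computer action in this turn failed."

def answer_turn(uses, toolset_name, run_computer, run_other):
    """Hypothetical helper: answer every tool_use of one turn, in order, as one user message."""
    results = []
    computer_failed = False
    for use in uses:
        if getattr(use, "toolset_name", None) != toolset_name:
            results.append(run_other(use))  # other tools still run after a computer failure
        elif computer_failed:
            # skipped, but it still needs a result
            results.append({
                "type": "tool_result", "tool_use_id": use.id, "toolset_name": toolset_name,
                "is_error": True, "content": NOT_EXECUTED,
            })
        else:
            result = run_computer(use)
            computer_failed = bool(result.get("is_error"))
            results.append(result)
    return {"role": "user", "content": results}
```

With the flag, a failing non-computer tool doesn't block later computer actions, and a successful one doesn't unblock them.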

## Implement a driver

```py
from anthropic.tools.computer import BetaAbstractComputerToolset20260801, BetaScreenshotResult, BetaToolsetCallContext
from anthropic.types.beta import BetaComputerLeftClickInput, BetaComputerScreenshotInput, BetaComputerTypeInput

class MyDesktop(BetaAbstractComputerToolset20260801):
    def __init__(self, backend, **options):
        super().__init__(**options)
        self.backend = backend  # whatever reaches your desktop: a VNC client, a remote-desktop API, xdotool

    def screenshot(self, context: BetaToolsetCallContext, input: BetaComputerScreenshotInput) -> BetaScreenshotResult:
        return BetaScreenshotResult(data=self.backend.png_base64())

    def left_click(self, context: BetaToolsetCallContext, input: BetaComputerLeftClickInput) -> None:
        self.backend.click(input.coordinate, input.text)  # screenshot pixels, not display pixels: see Coordinates

    def type(self, context: BetaToolsetCallContext, input: BetaComputerTypeInput) -> None:
        self.backend.type(input.text)

    def close(self) -> None:
        super().close()  # first: it waits for calls in flight
        self.backend.close()
```

Override the tools your backend supports: `key`, `hold_key`, `type`, `cursor_position`, `mouse_move`, `left_mouse_down`, `left_mouse_up`, `left_click`, `left_click_drag`, `right_click`, `middle_click`, `double_click`, `triple_click`, `scroll`, `wait`, `screenshot`, `zoom`. `input` is the parsed `BetaComputer<Tool>Input` from `anthropic.types.beta`, and its docstring is the tool's contract. A tool you don't override is sent to the API as `enabled: false`. For `AsyncAnthropic`, subclass `BetaAsyncAbstractComputerToolset20260801`, whose tools and `close` are `async def`.
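
If the backend's calls block, an async driver can move them off the event loop with `asyncio.to_thread`. This is a minimal sketch that assumes a blocking `backend` with `type` and `close` methods. `AsyncToolsetStandIn` is a hypothetical placeholder for `BetaAsyncAbstractComputerToolset20260801`, so the example runs without the SDK:

```py
import asyncio

class AsyncToolsetStandIn:
    """Hypothetical placeholder: subclass BetaAsyncAbstractComputerToolset20260801 in real code."""

    def __init__(self, **options):
        self.options = options

    async def close(self) -> None:
        pass

class MyAsyncDesktop(AsyncToolsetStandIn):
    def __init__(self, backend, **options):
        super().__init__(**options)
        self.backend = backend  # assumed to have blocking type() and close() methods

    async def type(self, context, input) -> None:
        # run the blocking call in a worker thread so the event loop stays free
        await asyncio.to_thread(self.backend.type, input.text)

    async def close(self) -> None:
        await super().close()  # first, as in the sync driver
        await asyncio.to_thread(self.backend.close)
```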

- **Results.** `screenshot` and `zoom` return a `BetaScreenshotResult`, and `cursor_position` a `BetaComputerCursorPositionResult`. Every other tool returns nothing, or one line of text for the model. The SDK never resizes an image, and the API rejects one that exceeds [the model's image limits](https://platform.claude.com/docs/en/agents-and-tools/tool-use/computer-use-tool#handle-coordinate-scaling-for-higher-resolutions). Capture a `zoom` region at display resolution, not from the scaled screenshot.
- **Coordinates.** Every coordinate the model sends is in pixels of the full screenshot, not of the display or a `zoom` image. Your driver scales each coordinate to display pixels, reports `cursor_position` back in screenshot pixels (rounded to `int`), and keeps the capture size fixed for the session.
- **Input values.** The SDK checks the types in `input`, not the values. Raise `ToolError` for a coordinate outside the display (don't clamp it) and for a `duration`, `repeat` or `scroll_amount` your backend should not honor.
- **Errors.** When a tool raises `ToolError` (from `anthropic.tools`) or any other exception, the model reads its text, unredacted, and the run continues. Keep error text to fixed phrases: an exception's message can carry screen content, a host name or a session token. The one exception is `ToolsetUsageError`, which signals a mistake in your code or options: it propagates and stops the run.
- **Try it without the API.** Pass a hand-built `BetaToolUseBlock` (from `anthropic.types.beta`) to `tool_result()`: `desktop.tool_result(BetaToolUseBlock(type="tool_use", id="toolu_1", toolset_name="computer", name="left_click", input={"coordinate": [640, 360]}))`.
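
The **Coordinates** and **Input values** rules might be implemented like this. It is a minimal sketch that assumes integer coordinates. `Scaler` and `check_limit` are hypothetical, and the local `ToolError` stands in for the one in `anthropic.tools`:

```py
from dataclasses import dataclass

class ToolError(Exception):
    """Stand-in for anthropic.tools.ToolError, so this sketch runs on its own."""

@dataclass(frozen=True)  # frozen: the capture size stays fixed for the session
class Scaler:
    """Hypothetical helper that maps between screenshot and display pixels."""

    display: tuple[int, int]  # (width, height) of the display
    capture: tuple[int, int]  # (width, height) of the screenshot the model sees

    def to_display(self, coordinate) -> tuple[int, int]:
        x, y = coordinate
        (dw, dh), (cw, ch) = self.display, self.capture
        if not (0 <= x < cw and 0 <= y < ch):
            raise ToolError("The coordinate is outside the screen.")  # refuse, don't clamp
        return x * dw // cw, y * dh // ch

    def to_screenshot(self, x: int, y: int) -> tuple[int, int]:
        (dw, dh), (cw, ch) = self.display, self.capture
        # min(): rounding up at the last display pixel must not leave the screenshot
        return min(round(x * cw / dw), cw - 1), min(round(y * ch / dh), ch - 1)

def check_limit(name: str, value: float, limit: float) -> None:
    """Hypothetical helper: refuse a duration, repeat or scroll_amount outside 0..limit."""
    if not 0 <= value <= limit:
        raise ToolError(f"{name} is out of range.")

scaler = Scaler(display=(2560, 1440), capture=(1280, 720))  # example sizes
print(scaler.to_display([640, 360]))  # (1280, 720)
```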
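
One way to follow the **Errors** rule is to wrap each backend call so the model only ever reads a fixed phrase. In this minimal sketch, `fixed_error` and the logger name are hypothetical, and the local `ToolError` stands in for the one in `anthropic.tools`:

```py
import logging
from contextlib import contextmanager

log = logging.getLogger("my_desktop")  # hypothetical logger name

class ToolError(Exception):
    """Stand-in for anthropic.tools.ToolError, so this sketch runs on its own."""

@contextmanager
def fixed_error(message: str):
    """Hypothetical helper: replace any backend exception with a fixed phrase."""
    try:
        yield
    except ToolError:
        raise  # already worded by the driver
    except Exception as exc:
        log.warning("backend call failed: %s", type(exc).__name__)  # the type only, never the text
        raise ToolError(message) from None  # `from None` hides the original from the traceback
```

Wrap only the backend call, as in `with fixed_error("The click failed."): self.backend.click(...)`. Wrapping the whole tool could also swallow a `ToolsetUsageError`, which is meant to stop the run.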

## Options

- `configs={"zoom": {"enabled": False}}` turns a tool off.
- `tool_configs={"cache_control": {"type": "ephemeral"}}` sets `cache_control` on the `tools[]` entry.
- `confirm=confirm` is called before each call runs, and only `True` approves: any other answer refuses the call, and so does an exception (raise `ToolError` to word the refusal). Without a `confirm`, nothing is asked, not even for clicks. The constructor requires a `confirm` while `type`, `key` or `hold_key` is enabled. Turning those three tools off doesn't stop key presses, because the `text` of a click, scroll or drag still reaches your driver. Show the approver the tool and its input, with every invisible character escaped: the model may be relaying screen content, and what the approver reads must be what runs.

```py
import json
from anthropic.tools.computer import BetaComputerConfirmContext

def confirm(context: BetaComputerConfirmContext) -> bool:
    # the `text` of a click, scroll or drag can press any key
    if context.member not in {"type", "key", "hold_key"} and not getattr(context.input, "text", None):
        return True
    # ask_user is your own prompt and must return True to approve
    # json.dumps escapes every non-ASCII and control character
    return ask_user(f"Allow {context.member}?\n{json.dumps(context.input.to_dict(), indent=2)}")
```
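
`ask_user` is yours to write. This minimal terminal sketch assumes a person is at stdin, and its `read` parameter is a hypothetical addition for testing. The last lines show what the `json.dumps` escaping gives the approver:

```py
import json

def ask_user(prompt: str, read=input) -> bool:
    """Approve only on an explicit "y". `read` is a hypothetical parameter for tests."""
    try:
        answer = read(f"{prompt}\n[y/N] ")
    except EOFError:  # nobody is there to answer: refuse
        return False
    return answer.strip().lower() == "y"

# a right-to-left override and a newline, both invisible if printed raw
shown = json.dumps({"text": "ls\u202e\n"})
print(shown)  # {"text": "ls\u202e\n"}
```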

**Hooks.** Override `execute(context, name, input)` and call `super().execute(...)` to run code around every call, or skip `super()` to forward every call to a remote desktop. `execute` runs after `confirm`, so nothing checks an input you change there. Overriding `execute` marks every tool as served, so the model is offered all of them: use `configs` to turn off the ones you don't serve.
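
Here is a minimal sketch of a timing hook, plus the `configs` that turns the unserved tools off. `TimedCalls`, `disable_unserved` and the logger name are hypothetical, and the sketch assumes `execute` returns the tool's result, so the hook passes it through:

```py
import logging
import time

log = logging.getLogger("my_desktop")  # hypothetical logger name

ALL_TOOLS = [
    "key", "hold_key", "type", "cursor_position", "mouse_move", "left_mouse_down", "left_mouse_up",
    "left_click", "left_click_drag", "right_click", "middle_click", "double_click", "triple_click",
    "scroll", "wait", "screenshot", "zoom",
]

def disable_unserved(served: set[str]) -> dict:
    """Hypothetical helper: a `configs` value that turns off every tool not in `served`."""
    return {name: {"enabled": False} for name in ALL_TOOLS if name not in served}

class TimedCalls:
    """Hypothetical mixin: list it before the driver class so super() reaches the driver."""

    def execute(self, context, name, input):
        start = time.monotonic()
        try:
            return super().execute(context, name, input)  # assumed to return the tool's result
        finally:
            # the name only: the input can carry typed secrets
            log.info("%s took %.3f s", name, time.monotonic() - start)
```

For the driver in this guide, that could be `class TimedDesktop(TimedCalls, MyDesktop): ...`, constructed with `configs=disable_unserved({"screenshot", "left_click", "type"})`.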

## Running a computer toolset safely

What is on the screen steers the model: a page, a document or a message can try to make it type into the wrong window or trigger consequential actions. Before you run a driver against anything but a throwaway machine:

1. **Isolate the desktop.** Run it in one container or VM per session, with no credentials or host mounts and egress only to the hosts the task needs. Keep the model loop, the toolset and the API key outside it.
2. **Gate consequential actions with `confirm`.** It sees the tool and its input, not what a click does on the screen. If the desktop has applications that can send, pay or delete, have a person approve clicks too. With a terminal, a run dialog or a launcher focused, whatever is typed runs as a command. The `text` of a click, scroll or drag can press any key, so ask about those calls too.
3. **Treat the screen as untrusted.** Never execute, store as trusted or forward screen contents, window titles or clipboard text unchecked.
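
For a desktop that can send, pay or delete, one option for step 2 is an allowlist: approve only the tools that leave the desktop unchanged, and ask about everything else. In this minimal sketch, `make_strict_confirm` and its `ask` callback are hypothetical, and the contents of `READ_ONLY` are an assumption to check against your driver:

```py
import json

# assumption: in your driver these tools never change the desktop
READ_ONLY = {"screenshot", "zoom", "cursor_position", "wait"}

def make_strict_confirm(ask):
    """Hypothetical factory: `ask` shows a prompt to a person and returns their answer."""
    def confirm(context) -> bool:
        if context.member in READ_ONLY:
            return True
        # clicks, drags, scrolls and key presses all reach a person
        prompt = f"Allow {context.member}?\n{json.dumps(context.input.to_dict(), indent=2)}"
        return ask(prompt) is True
    return confirm
```

An allowlist fails closed: any tool you forget to list is asked about rather than approved.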
