# Message Helpers

## Streaming Responses

```python
from anthropic import AsyncAnthropic

client = AsyncAnthropic()

async with client.messages.stream(
    max_tokens=1024,
    messages=[
        {
            "role": "user",
            "content": "Say hello there!",
        }
    ],
    model="claude-sonnet-5-6",
) as stream:
    async for text in stream.text_stream:
        print(text, end="", flush=True)
    print()
```

`client.messages.stream()` returns a `MessageStreamManager`, a context manager that yields a `MessageStream`. The stream is iterable, emits events and accumulates messages.

Alternatively, you can use `client.messages.create(..., stream=True)`, which returns an
iterable of the events in the stream and uses less memory (most notably, it does not accumulate a final message
object for you).
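
A minimal sketch of consuming those raw events with the synchronous client. The `print_raw_text` helper is hypothetical, and it assumes the standard `content_block_delta` event carrying a `text_delta`:

```python
def print_raw_text(client) -> None:
    """Hypothetical helper: print text deltas without accumulating a message."""
    stream = client.messages.create(
        max_tokens=1024,
        messages=[{"role": "user", "content": "Say hello there!"}],
        model="claude-sonnet-5-6",
        stream=True,
    )
    for event in stream:
        # Raw streams have no `text` event, so read the text from the delta itself.
        if event.type == "content_block_delta" and event.delta.type == "text_delta":
            print(event.delta.text, end="", flush=True)
    print()
```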

The stream is cancelled when the context manager exits, but you can also close it early by calling `stream.close()`.
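
For instance, one way to stop reading once you have enough text might look like this. The `read_prefix` helper and its `limit` parameter are hypothetical, and `client` is assumed to be an `AsyncAnthropic` instance:

```python
async def read_prefix(client, limit: int) -> str:
    """Hypothetical helper: return at most `limit` characters of the reply."""
    received = ""
    async with client.messages.stream(
        max_tokens=1024,
        messages=[{"role": "user", "content": "Say hello there!"}],
        model="claude-sonnet-5-6",
    ) as stream:
        async for text in stream.text_stream:
            received += text
            if len(received) >= limit:
                await stream.close()  # abort the request instead of reading the rest
                break
    return received[:limit]
```

Leaving the `async with` block would also cancel the stream; the explicit `close()` matters most when more work follows inside the block.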

See an example of streaming helpers in action in [`examples/messages_stream.py`](examples/messages_stream.py).

> [!NOTE]
> The synchronous client has the same interface, just without `async`/`await`.

### Lenses

#### `.text_stream`

Provides an iterator over just the text deltas in the stream:

```py
async for text in stream.text_stream:
    print(text, end="", flush=True)
print()
```

### Events

The events listed here are only the event types that the SDK extends. For a full list of the events returned by the API, see [these docs](https://docs.anthropic.com/en/api/messages-streaming#event-types).

```py
from anthropic import AsyncAnthropic

client = AsyncAnthropic()

async with client.messages.stream(
    max_tokens=1024,
    messages=[
        {
            "role": "user",
            "content": "Say hello there!",
        }
    ],
    model="claude-sonnet-5-6",
) as stream:
    async for event in stream:
        if event.type == "text":
            print(event.text, end="", flush=True)
        elif event.type == "content_block_stop":
            print("\n\ncontent block finished accumulating:", event.content_block)

    print()

# you can still get the accumulated final message outside of
# the context manager, as long as the entire stream was consumed
# inside of the context manager
accumulated = await stream.get_final_message()
print("accumulated message: ", accumulated.to_json())
```

#### `text`

This event is yielded whenever the API returns a text `content_block_delta` event. It includes the delta and the accumulated snapshot, e.g.

```py
if event.type == "text":
    event.text  # " there"
    event.snapshot  # "Hello, there"
```

#### `input_json`

This event is yielded whenever the API returns a JSON `content_block_delta` event. It includes the delta and the accumulated snapshot, e.g.

```py
if event.type == "input_json":
    event.partial_json  # ' there"'
    event.snapshot  # '{"message": "Hello, there"'
```

#### `message_stop`

This event is yielded when a full `Message` object has been accumulated.

```py
if event.type == "message_stop":
    event.message  # Message
```

#### `content_block_stop`

This event is yielded when a full `ContentBlock` object has been accumulated.

```py
if event.type == "content_block_stop":
    event.content_block  # ContentBlock
```

With `resumption` enabled and the `resumption-2026-10-08` beta, a response can stop in the middle of a block. In `client.beta.messages.stream()`:

- `event.incomplete` is `True` for the block that was cut off, and `event.content_block` is an `incomplete_*` block, such as `incomplete_tool_use`. The message has it in `incomplete_content`, not `content`.
- When you resume the turn, the response repeats the output of that block. Events for the repeated output have `replayed` set to `True`, and `.text_stream` skips them.
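
These two rules can be sketched as an event loop that keeps only new text and records the block that was cut off. The `collect_new_output` helper is hypothetical, and `stream` is assumed to be the async stream from `client.beta.messages.stream()`:

```python
async def collect_new_output(stream):
    """Hypothetical helper: return (new text, cut-off block or None)."""
    new_text = []
    cut_off = None
    async for event in stream:
        # Assumption: not every event type has `replayed`, so default to False.
        if getattr(event, "replayed", False):
            continue  # repeated output from the block that was cut off earlier
        if event.type == "text":
            new_text.append(event.text)
        elif event.type == "content_block_stop" and event.incomplete:
            cut_off = event.content_block  # an `incomplete_*` block
    return "".join(new_text), cut_off
```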

### Methods

#### `await .close()`

Aborts the request.

#### `await .until_done()`

Blocks until the stream has been read to completion.

#### `await .get_final_message()`

Blocks until the stream has been read to completion and returns the accumulated `Message` object.

#### `await .get_final_text()`

> [!NOTE]
> Currently the API will only ever return 1 content block

Blocks until the stream has been read to completion and returns all `text` content blocks concatenated together.
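
If you don't need the individual events, a short sketch like this one reads the stream through these methods alone. The `ask` helper is hypothetical, and `client` is assumed to be an `AsyncAnthropic` instance:

```python
from typing import Optional


async def ask(client, prompt: str) -> tuple[str, Optional[str]]:
    """Hypothetical helper: return the reply text and its stop reason."""
    async with client.messages.stream(
        max_tokens=1024,
        messages=[{"role": "user", "content": prompt}],
        model="claude-sonnet-5-6",
    ) as stream:
        text = await stream.get_final_text()  # reads the stream to completion
        message = await stream.get_final_message()  # already accumulated by now
    return text, message.stop_reason
```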

## Message Threads

A message thread (beta) keeps the conversation on the server, so each request sends only the new messages instead of the whole history. `client.beta.messages.thread(...)` accepts the same arguments as `create()` and sends nothing until the first turn.

```py
from anthropic import Anthropic

client = Anthropic()

thread = client.beta.messages.thread(
    model="claude-sonnet-5-6",
    max_tokens=1024,
    system="You are a support agent for Acme.",
)

first = thread.send({"role": "user", "content": "My order #4821 hasn't arrived."})
second = thread.send({"role": "user", "content": "It's been two weeks."})
```

`thread.tool_runner()` runs the [tool loop](tools.md#tool-runner) over this thread.

With `resumption` enabled and the `resumption-2026-10-08` beta, a reply can stop before it is complete. To resume it, call `send()` with no messages. If the reply stopped inside `thread.tool_runner()`, call `thread.tool_runner()` again instead. A runner from `client.beta.messages.tool_runner()` doesn't expose its thread, so it can't be resumed this way.
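
A manual resume loop could be sketched as follows. The `send_and_finish` helper, its `stopped_early` predicate and its `max_resumes` cap are hypothetical; deciding what counts as stopped early is left to the caller:

```python
def send_and_finish(thread, message, stopped_early, max_resumes: int = 3) -> list:
    """Hypothetical helper: send a message, then resume a bounded number of times."""
    replies = [thread.send(message)]
    for _ in range(max_resumes):
        if not stopped_early(replies[-1]):
            break
        replies.append(thread.send())  # no messages: continue the same turn
    return replies
```

A predicate such as `lambda reply: reply.stop_reason in ("max_tokens", "pause_turn")` is one possible starting point.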

Objects you pass aren't copied, so edits to them can reach later requests, including automatic resumes. Give each user their own thread and their own objects.
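
One way to keep users apart is to deep-copy the shared parameters for each thread. In this sketch, `BASE_PARAMS`, `thread_for` and the in-memory cache are hypothetical:

```python
import copy

# Hypothetical shared defaults; the nested list and dict are mutable.
BASE_PARAMS = {
    "model": "claude-sonnet-5-6",
    "max_tokens": 1024,
    "system": [{"type": "text", "text": "You are a support agent for Acme."}],
}

_threads = {}


def thread_for(client, user_id: str):
    """Hypothetical helper: return one thread per user, each with its own objects."""
    if user_id not in _threads:
        # A deep copy stops edits for one user from reaching another user's requests.
        _threads[user_id] = client.beta.messages.thread(**copy.deepcopy(BASE_PARAMS))
    return _threads[user_id]
```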

If you use a tool runner or might resume by hand, set credentials and MCP servers on the thread or runner, not per call. With `thread.tool_runner()`, set MCP servers on the thread, and pass the runner's request options again each time you call it. A tool runner sends tool results without the arguments of an earlier call. Pass per-call values again after a failed call, after a stream that ended early, when you pass a resumption token, or when you disable `resumption`.
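
A small wrapper can make that split explicit. The `ToolSession` class is hypothetical, and it assumes `thread.tool_runner()` takes its options as keyword arguments and is iterable with the synchronous client:

```python
class ToolSession:
    """Hypothetical wrapper: MCP servers live on the thread, runner options are re-sent."""

    def __init__(self, client, *, mcp_servers, runner_options, **thread_params):
        # Set once, on the thread, so tool results and resumes keep them.
        self.thread = client.beta.messages.thread(mcp_servers=mcp_servers, **thread_params)
        self._runner_options = runner_options

    def run(self) -> list:
        # Assumption: options are keyword arguments; they are passed on every call.
        return list(self.thread.tool_runner(**self._runner_options))
```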

With `resumption` enabled, when a call's reply stops early, that call's arguments (credentials included) carry over to the resume unless you pass new ones or replace them with `thread.update()`. Use `thread.update()` with a tool runner too, because `set_messages_params()` doesn't replace them if you edit a value in place or pass the thread's own value. The stopped call's `fallback_credit_token` doesn't carry over. New `extra_headers` replace all the earlier ones, `Authorization` included. For most request fields, the API rejects a resume that changes them.
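
Because headers are replaced rather than merged, a sketch like this one merges them before resuming. The `resume_with_headers` helper is hypothetical, and it assumes `send()` accepts `extra_headers` as a keyword argument:

```python
def resume_with_headers(thread, earlier_headers: dict, new_headers: dict):
    """Hypothetical helper: resume a turn without dropping earlier headers."""
    # Keeps entries such as `Authorization` unless `new_headers` overrides them.
    merged = {**earlier_headers, **new_headers}
    # Assumption: `send()` takes `extra_headers` per call.
    return thread.send(extra_headers=merged)
```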

A tool runner that resumes a turn also runs the turn's earlier tool calls, even after a `break`. These calls are not in the message the runner yields. The exception is calls that were in the `deferred_tool_calls` of an earlier runner on the same thread when you left its loop early. To choose which calls run, finish the turn with `send()` instead, then answer its calls in `thread.messages` yourself.

If `send()` or `stream()` fails, compare the length of `thread.messages` with its length before the call. If it is longer, the thread kept your message: call `send()` with no messages to try again, because sending the message again would repeat it. If it is not longer, make the same call again. A retry can resend the whole history, so pass strings and lists, not open files, generators or paths that change.
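
A minimal single-retry sketch of that rule, where `send_with_retry` and its `retry_on` parameter are hypothetical:

```python
def send_with_retry(thread, message, retry_on):
    """Hypothetical helper: retry once without repeating a message the thread kept."""
    length_before = len(thread.messages)
    try:
        return thread.send(message)
    except retry_on:
        if len(thread.messages) > length_before:
            return thread.send()  # the thread kept the message, so don't repeat it
        return thread.send(message)  # the message was not kept, so repeat the call
```

Passing specific exception types, such as `anthropic.APIConnectionError`, avoids retrying errors that would fail the same way again.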

After an automatic resume fails or you leave its stream, trying again starts the call over, so output is billed again and tools can run again. The thread keeps that call's container, and also its `system` and `tools` if that call created the thread. If the call started that container, use `thread.update()` before you try again to set `container` to `None`, or to just `{"skills": [...]}` if it has skills. If you gave the thread a resumption token and the thread didn't keep your message, pass the token again.

See [`examples/message_threads.py`](examples/message_threads.py).

## Resuming a turn automatically

`BetaAutoResumeMiddleware` finishes turns that stop early, so that one call returns the whole turn. When a response stops at `max_tokens`, the server timeout or `pause_turn`, the middleware sends another request that continues where the response stopped.

```py
from anthropic import Anthropic, BetaAutoResumeMiddleware

client = Anthropic(middleware=[BetaAutoResumeMiddleware(max_resumes=3)])
```

- `max_resumes` is the maximum number of times to resume one turn. `should_resume` is a function that decides, each time, whether to resume; it can be async with an async client. Pass one or both. A turn that reaches the limit is returned as it is.
- To use different limits for one call, add another `BetaAutoResumeMiddleware` with `client.with_middleware()`. The last one added applies.
- To turn it off for one call, pass `resumption={"type": "disabled"}`.
- The API cannot resume most requests that have a small `max_tokens`, `stop_sequences`, an output format or a strict tool.
- `max_tokens` and `timeout` apply to each request, not to the whole turn.
- `usage` is the total of the turn. If more than one model served the turn, `usage` covers only the last one, and `usage.iterations` covers them all.
- If a request that resumes the turn fails, the call raises its error.
- If a block was cut off and the turn was not resumed, the block is in `incomplete_content`, not `content`.
- With `parse()` or `stream()`, `parsed_output` is `None` for an answer that is still cut off, unless a complete text block came before it.
- A [thread](#message-threads) resumes its turns within the same limits.
- Pass it to `middleware` or `with_middleware()` directly. If you wrap it in another middleware, threads do not resume and tool runners ignore its limits.
- It does not apply to requests that set `thread` themselves, to `count_tokens()` or to batches. If one of these needs the `resumption-2026-10-08` beta, pass it in `betas`.
- It cannot be combined with `BetaRefusalFallbackMiddleware`. To handle refusals, use the `fallbacks` request param, where it is available. Fallbacks are not tried once a turn resumes. With auto-resume on, a fallback model starts the text again instead of continuing it, so text before a `fallback` block can be repeated after it. To avoid showing it twice, clear the reply's displayed text since the last tool result when that block arrives, and send the history back unchanged. `text_stream` does not include the block, so read the stream's events instead.
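
Handling the `fallback` block while displaying text might look like this sketch. The `displayed_text` helper is hypothetical. It assumes the block surfaces through `content_block_stop` with type `fallback` before the fallback model's text, and that tool result block types end in `tool_result`:

```python
def displayed_text(events) -> str:
    """Hypothetical helper: build the text to show without fallback repeats."""
    kept = []  # text up to the last tool result
    pending = []  # text since the last tool result
    for event in events:
        if event.type == "text":
            pending.append(event.text)
        elif event.type == "content_block_stop":
            block_type = event.content_block.type
            if block_type == "fallback":  # assumption: how the block surfaces
                pending.clear()  # the fallback model starts this text again
            elif block_type.endswith("tool_result"):  # assumption: naming pattern
                kept.extend(pending)
                pending.clear()
    return "".join(kept + pending)
```

This only changes what you display; the history you send back stays unchanged.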

## MCP Helpers

This SDK provides helpers for integrating with [Model Context Protocol (MCP)](https://modelcontextprotocol.io/) servers. These helpers convert MCP types to Anthropic API types, reducing boilerplate when working with MCP tools, prompts, and resources.

> **Note:** The Claude API also supports an [`mcp_servers` parameter](https://docs.anthropic.com/en/docs/agents-and-tools/mcp) that lets Claude connect directly to remote MCP servers.
>
> - Use `mcp_servers` when you have remote servers accessible via URL and only need tool support.
> - Use the MCP helpers when you need local MCP servers, prompts, resources, or more control over the MCP connection.

> **Requires:** `pip install "anthropic[mcp]"` (Python 3.10+)

### Using MCP tools with tool_runner

```py
from anthropic import AsyncAnthropic
from anthropic.lib.tools.mcp import async_mcp_tool
from mcp import ClientSession
from mcp.client.stdio import stdio_client, StdioServerParameters

client = AsyncAnthropic()

async with stdio_client(StdioServerParameters(command="mcp-server")) as (read, write):
    async with ClientSession(read, write) as mcp_client:
        await mcp_client.initialize()

        tools_result = await mcp_client.list_tools()
        runner = client.beta.messages.tool_runner(
            model="claude-sonnet-5-6",
            max_tokens=1024,
            messages=[{"role": "user", "content": "Use the available tools"}],
            tools=[async_mcp_tool(t, mcp_client) for t in tools_result.tools],
        )
        async for message in runner:
            print(message)
```

> [!TIP]
> If you're using the sync client, replace `async_mcp_tool` with `mcp_tool`.

### Using MCP prompts

```py
from anthropic.lib.tools.mcp import mcp_message

prompt = await mcp_client.get_prompt(name="my-prompt")
response = await client.beta.messages.create(
    model="claude-sonnet-5-6",
    max_tokens=1024,
    messages=[mcp_message(m) for m in prompt.messages],
)
```

### Using MCP resources as content

```py
from anthropic.lib.tools.mcp import mcp_resource_to_content

resource = await mcp_client.read_resource(uri="file:///path/to/doc.txt")
response = await client.beta.messages.create(
    model="claude-sonnet-5-6",
    max_tokens=1024,
    messages=[{
        "role": "user",
        "content": [
            mcp_resource_to_content(resource),
            {"type": "text", "text": "Summarize this document"},
        ],
    }],
)
```

### Uploading MCP resources as files

```py
from anthropic.lib.tools.mcp import mcp_resource_to_file

resource = await mcp_client.read_resource(uri="file:///path/to/data.json")
uploaded = await client.files.upload(file=mcp_resource_to_file(resource))
```

### Error handling

The conversion functions raise `UnsupportedMCPValueError` if an MCP value cannot be converted to a format supported by the Claude API (e.g., unsupported content type like audio, unsupported MIME type).
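
A sketch of skipping resources that can't be converted. The `convert_resources` helper is hypothetical, and it assumes `UnsupportedMCPValueError` is importable from the same module as the conversion functions:

```python
def convert_resources(resources):
    """Hypothetical helper: return (content blocks, resources that were skipped)."""
    # Imported here so the module still loads without the optional `mcp` extra.
    # Assumption: the exception is exported from this module.
    from anthropic.lib.tools.mcp import UnsupportedMCPValueError, mcp_resource_to_content

    content, skipped = [], []
    for resource in resources:
        try:
            content.append(mcp_resource_to_content(resource))
        except UnsupportedMCPValueError:
            skipped.append(resource)  # e.g. an unsupported MIME type
    return content, skipped
```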

# Self-Hosted Environment Runner

For running a managed agent's tools locally against a self-hosted environment, the SDK exposes three pieces:

- `client.beta.environments.work.worker(...)` — the full worker (an `EnvironmentWorker`): polls the
  environment for work and, for each session, sets up the workdir and skills, runs your tools, and keeps
  the work item alive until the session is done. `worker.handle_item(...)` does the same for one item
  you've already claimed. Async only.
- `client.beta.sessions.events.tool_runner(...)` — runs the matching tool for each call the session is
  waiting on, posts the result, and yields a `DispatchedToolCall`. Use it directly to observe each call.
  Async only. It sends no heartbeats for the work item; the worker does.
- `client.beta.environments.work.poller(...)` — polling only: claims work items and yields each one.
  Async only.

The standard `agent_toolset_20260401` implementations (`bash`, `read`, `write`, `edit`, `glob`,
`grep`) plus the workdir/skills `AgentToolContext` live in `anthropic.lib.tools.agent_toolset`.

The high-level worker is one object:

```python
import os
from anthropic import AsyncAnthropic
from anthropic.lib.tools import beta_async_tool
from anthropic.lib.tools.agent_toolset import beta_agent_toolset_20260401

client = AsyncAnthropic()


@beta_async_tool
async def deploy(target: str) -> str:
    """Deploy to the given target."""
    ...  # your own tool logic


await client.beta.environments.work.worker(
    environment_id=os.environ["ANTHROPIC_ENVIRONMENT_ID"],
    environment_key=os.environ["ANTHROPIC_ENVIRONMENT_KEY"],
    workdir="/workspace",
    # A list, or a function of each session's `AgentToolContext`. Defaults to `beta_agent_toolset_20260401(env)`.
    tools=lambda env: [*beta_agent_toolset_20260401(env), deploy],
).run()  # loops until the task is cancelled
```

If you already hold a claimed work item — e.g. an `ant beta:worker poll --on-work` script handed one to a
fresh process — call `handle_item`. With no arguments it reads `ANTHROPIC_WORK_ID`,
`ANTHROPIC_ENVIRONMENT_ID`, `ANTHROPIC_SESSION_ID` and `ANTHROPIC_ENVIRONMENT_KEY`, which that command sets:

```python
await client.beta.environments.work.worker(workdir="/workspace", tools=tools).handle_item()
```

Pass the values explicitly when you have the objects in hand (e.g. you iterate the poller yourself, with
`auto_stop=False` because `handle_item` stops the item):

```python
await client.beta.environments.work.worker(workdir="/workspace", tools=tools).handle_item(
    work_id=work.id,
    environment_id=work.environment_id,
    session_id=work.data.id,
    environment_key=environment_key,
    work_secret=work.secret,
)
```
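
Putting the poller and `handle_item` together might look like this sketch. The `serve` helper is hypothetical, and `client` is assumed to be an `AsyncAnthropic` instance:

```python
async def serve(client, environment_id: str, environment_key: str, tools) -> None:
    """Hypothetical helper: claim work items and hand session items to a worker."""
    async for work in client.beta.environments.work.poller(
        environment_id=environment_id,
        environment_key=environment_key,
        auto_stop=False,  # `handle_item` stops the item itself
    ):
        if work.data.type != "session":
            continue  # only session items have a session ID to pass along
        await client.beta.environments.work.worker(workdir="/workspace", tools=tools).handle_item(
            work_id=work.id,
            environment_id=work.environment_id,
            session_id=work.data.id,
            environment_key=environment_key,
            work_secret=work.secret,
        )
```

Items skipped by the `continue` never reach `handle_item`, so with `auto_stop=False` you may need to deal with them separately.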

If you want to observe each tool call (or wire up the workdir / poller yourself), use the
session tool runner directly:

```python
from anthropic import AsyncAnthropic
from anthropic.lib.tools.agent_toolset import AgentToolContext, beta_agent_toolset_20260401

client = AsyncAnthropic()

async for work in client.beta.environments.work.poller(
    environment_id=..., environment_key=environment_key,
):
    if work.data.type != "session":
        continue
    # With `client` and `session`, `AgentToolContext` downloads the skills into `{workdir}/skills/`.
    session = await client.beta.sessions.retrieve(work.data.id)
    async with AgentToolContext(workdir="/workspace", client=client, session=session) as env:
        async for call in client.beta.sessions.events.tool_runner(
            work.data.id,
            tools=beta_agent_toolset_20260401(env),
            environment_key=environment_key,
        ):
            print(f"{call.name} -> {'error' if call.is_error else 'ok'}")
```

`beta_agent_toolset_20260401(env)` returns a plain `list[BetaAsyncFunctionTool]`. Filter or extend
it directly:

```python
from anthropic.lib.tools import beta_async_tool
from anthropic.lib.tools.agent_toolset import beta_read_tool, beta_agent_toolset_20260401

tools = [*beta_agent_toolset_20260401(env), deploy]
tools = [t for t in beta_agent_toolset_20260401(env) if t.name != "bash"]
```

> **Don't pass `bash` to the Messages tool runner.** `client.beta.messages.tool_runner(...)` does not
> call a tool's `close`, so it leaks a shell per run. Use the session tool runner or the worker, or drop
> `bash` as above.

> **Calls run one at a time by default.** Pass a higher `max_concurrent_calls` (`None` for no limit) to
> run the calls of different session threads concurrently. Your tools must then be safe to call
> concurrently.
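
One common way to make a tool safe under concurrency is to guard its shared state with a lock. In this sketch, `make_reserve_tool` and `stock` are hypothetical, the event loop is assumed to be `asyncio`, and the `@beta_async_tool` wrapping is left out:

```python
import asyncio


def make_reserve_tool(stock: dict):
    """Hypothetical factory: the returned tool shares `stock` across calls."""
    lock = asyncio.Lock()  # assumption: running on the asyncio event loop

    async def reserve(item: str) -> str:
        """Reserve one unit of an item."""
        # The lock keeps the read and the write together across the await.
        async with lock:
            available = stock.get(item, 0)
            if available == 0:
                return f"{item} is out of stock"
            await asyncio.sleep(0)  # stands in for real I/O
            stock[item] = available - 1
            return f"reserved {item}"

    return reserve
```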

> **Writing tools.** Keep async tools non-blocking: run blocking work with `anyio.to_thread.run_sync`,
> or write a sync tool (`@beta_tool`), which can call async code with `anyio.from_thread.run`. An interrupt
> or the 325 s limit can cancel a call, so shield any cleanup that an async tool awaits.

The `bash` tool runs unrestricted commands on the host, so run the worker inside a container or other
isolation boundary you control. The file tools are confined to the workdir. `bash` does not inherit the
runner's `ANTHROPIC_*` variables; pass `AgentToolContext(env=...)` to set its environment.
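
One cautious approach is to build that environment from an allowlist. The `bash_env` helper and its default names are hypothetical, and the sketch assumes `env` takes a mapping of variable names to values:

```python
import os


def bash_env(allowed=("PATH", "HOME", "LANG"), **extra: str) -> dict:
    """Hypothetical helper: copy only allowlisted variables, then add your own."""
    env = {name: os.environ[name] for name in allowed if name in os.environ}
    env.update(extra)
    return env
```

You could then pass it as `AgentToolContext(workdir="/workspace", env=bash_env(CI="1"))`.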

See [`examples/managed-agents-self-hosted-sandbox-worker.py`](examples/managed-agents-self-hosted-sandbox-worker.py) for a complete example.
