# Tools helpers

To define a tool, apply the `@beta_tool` decorator to any Python function:

```python
from anthropic import beta_tool

@beta_tool
def sum(left: int, right: int) -> str:
    """Adds two integers together.
    Args:
        left (int): The first integer to add.
        right (int): The second integer to add.
    Returns:
        int: The sum of left and right integers.
    """

    return str(left + right)
```

> [!TIP]
> If you're using the async client, replace `@beta_tool` with `@beta_async_tool` and define the function with `async def`.

The `@beta_tool` decorator inspects the function's arguments and docstring to extract a JSON schema representation of the function. In this case, the result is:

```json
{
  "name": "sum",
  "description": "Adds two integers together.",
  "input_schema": {
    "additionalProperties": false,
    "properties": {
      "left": {
        "description": "The first integer to add.",
        "title": "Left",
        "type": "integer"
      },
      "right": {
        "description": "The second integer to add.",
        "title": "Right",
        "type": "integer"
      }
    },
    "required": ["left", "right"],
    "type": "object"
  }
}
```
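
To show where each field can come from, here is a minimal standard-library sketch of the same mapping from signature and docstring to schema. It is not the SDK's implementation: `build_schema`, `JSON_TYPES` and `add` are hypothetical names, and it assumes scalar type hints and Google-style `name (type): text` argument lines.

```python
import inspect
import re
from typing import get_type_hints

# Assumption: only these scalar annotations are handled.
JSON_TYPES = {int: "integer", float: "number", str: "string", bool: "boolean"}


def build_schema(func):
    """Hypothetical helper: derive a tool definition from a function."""
    doc = inspect.getdoc(func) or ""
    # Collect argument lines such as "left (int): The first integer to add."
    arg_docs = dict(re.findall(r"^\s+(\w+) \(.+?\): (.+)$", doc, flags=re.MULTILINE))
    hints = get_type_hints(func)
    properties, required = {}, []
    for name, param in inspect.signature(func).parameters.items():
        properties[name] = {
            "description": arg_docs.get(name, ""),
            "title": name.replace("_", " ").title(),
            "type": JSON_TYPES[hints[name]],
        }
        # Arguments without a default value are listed as required.
        if param.default is inspect.Parameter.empty:
            required.append(name)
    return {
        "name": func.__name__,
        "description": doc.split("\n", 1)[0],  # first docstring line only
        "input_schema": {
            "additionalProperties": False,
            "properties": properties,
            "required": required,
            "type": "object",
        },
    }


def add(left: int, right: int) -> str:
    """Adds two integers together.
    Args:
        left (int): The first integer to add.
        right (int): The second integer to add.
    """
    return str(left + right)


schema = build_schema(add)
print(schema["input_schema"]["required"])  # ['left', 'right']
```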

If you want to handle calling the tool yourself, you can pass the tool to the API like so:

```python
message = client.beta.messages.create(
    tools=[get_weather],
    # ...
    max_tokens=1024,
    model="claude-sonnet-5-6",
    messages=[{"role": "user", "content": "What is 2 + 2?"}],
)
```

Or you can use our [tool runner](#tool-runner), which calls the tool for you!
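
When you call tools yourself, each `tool_use` block in the reply needs a matching `tool_result` block in the next user message. A minimal sketch of that step, using plain dicts in place of the SDK's response objects; `answer_tool_calls`, `TOOLS`, `add` and the block ID are hypothetical.

```python
def add(left: int, right: int) -> str:
    return str(left + right)


# Hypothetical lookup table from tool name to Python function.
TOOLS = {"sum": add}


def answer_tool_calls(content):
    """Hypothetical helper: run each requested tool and build the next user message."""
    results = [
        {
            "type": "tool_result",
            "tool_use_id": block["id"],  # ties the result to its call
            "content": TOOLS[block["name"]](**block["input"]),
        }
        for block in content
        if block["type"] == "tool_use"
    ]
    return {"role": "user", "content": results}


# Assumed reply content, written by hand for illustration.
reply_content = [
    {"type": "text", "text": "Let me add those."},
    {"type": "tool_use", "id": "toolu_example", "name": "sum", "input": {"left": 2, "right": 2}},
]
follow_up = answer_tool_calls(reply_content)
print(follow_up["content"][0]["content"])  # 4
```

You would then append the assistant reply and `follow_up` to `messages` and send the request again.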

## Tool runner

We provide a `client.beta.messages.tool_runner()` method that can automatically call tools defined with `@beta_tool()`. It returns a `BetaToolRunner`, an iterator that yields a new `BetaMessage` instance from an API call on each iteration. Iteration is driven by each message's `stop_reason`:

- On `tool_use`, the runner executes the requested tools and sends the results back.
- On `pause_turn` or `compaction`, it sends the turn back unchanged so the server can resume it.
- On any other stop reason, it stops after yielding that final message, without running tools.

With `resumption` enabled (beta), the runner sends the token of a `pause_turn`, or disables `resumption` if there is none. With the `resumption-2026-10-08` beta, it does not run the calls that come before a `fallback` block. With [`BetaAutoResumeMiddleware`](helpers.md#resuming-a-turn-automatically) on the client, it also stops at a `pause_turn` that reached the middleware's limits.

```py
import rich
from anthropic import Anthropic

client = Anthropic()

runner = client.beta.messages.tool_runner(
    max_tokens=1024,
    model="claude-sonnet-5-6",
    tools=[sum],
    messages=[{"role": "user", "content": "What is 9 + 10?"}],
)
for message in runner:
    rich.print(message)
```
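
The `stop_reason` rules can be modelled as a small loop. This is a rough sketch rather than the runner's code: `next_step` and `toy_runner` are hypothetical, replies are reduced to their stop reasons, and resumption and the middleware are left out.

```python
def next_step(stop_reason):
    """Hypothetical helper: what happens after a message with this stop reason."""
    if stop_reason == "tool_use":
        return "run tools and send results"
    if stop_reason in ("pause_turn", "compaction"):
        return "send the turn back unchanged"
    return "stop"


def toy_runner(stop_reasons, log):
    """Hypothetical stand-in for the runner; each item plays one API reply."""
    for reason in stop_reasons:
        yield reason  # your loop body sees the message first
        step = next_step(reason)
        log.append(step)
        if step == "stop":
            return  # the final message was already yielded


steps = []
seen = list(toy_runner(["tool_use", "pause_turn", "end_turn", "tool_use"], steps))
print(seen)  # ['tool_use', 'pause_turn', 'end_turn']
```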

Leaving the loop early does not end the runner: `runner.until_done()` resumes it and returns the final message. To stop a runner you will not resume, call `runner.close()` (`await runner.close()` for the async runner), which also ends its OpenTelemetry span.
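
A minimal sketch of the two ways to leave a loop, using a hypothetical `ToyRunner` in place of the real one.

```python
from contextlib import closing


class ToyRunner:
    """Hypothetical stand-in that replays a fixed list of messages."""

    def __init__(self, messages):
        self._messages = iter(messages)
        self._last = None
        self.closed = False

    def __iter__(self):
        return self

    def __next__(self):
        self._last = next(self._messages)
        return self._last

    def until_done(self):
        for _ in self:  # consume whatever is left
            pass
        return self._last

    def close(self):
        self.closed = True


# Leave early, then resume and get the final message.
resumed = ToyRunner(["first", "second", "final"])
for message in resumed:
    break
final = resumed.until_done()
print(final)  # final

# Leave early for good: closing() calls close() when the block exits.
abandoned = ToyRunner(["first", "second", "final"])
with closing(abandoned):
    for message in abandoned:
        break
```

`contextlib.closing` also calls `close()` when the loop body raises, which makes it a convenient wrapper for a sync runner you won't resume.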

The tool runner keeps its conversation in a [message thread](helpers.md#message-threads) by default; pass `thread=False` to send the whole history with every request. `system` and `tools` cannot change during a run unless the runner was created with `thread=False`.

### Running tools while the reply streams

By default, the runner runs a reply's tools after your loop body for that reply ends. With `run_tools_eagerly=True` and `stream=True`, each tool runs as soon as the model finishes writing its call. To hold a call until your loop body ends, pass it to `runner.defer_tool_call()` when you see it in the stream; at that point it won't have run yet. `runner.deferred_tool_calls` lists the held calls, so read it after the stream ends.

```py
runner = client.beta.messages.tool_runner(
    max_tokens=1024,
    model="claude-sonnet-5-6",
    tools=[list_files, delete_file],
    messages=[{"role": "user", "content": "Clean up the log files in /tmp/demo."}],
    stream=True,
    run_tools_eagerly=True,
)
for stream in runner:
    for event in stream:
        if event.type == "content_block_start" and event.content_block.type == "tool_use":
            if event.content_block.name == "delete_file":
                runner.defer_tool_call(event.content_block)

    # `confirm` is your own function for approving the held calls
    held = runner.deferred_tool_calls
    if held and not confirm(held):
        break
```

Here, `break` means the held call never runs. A call that ran while the reply streamed can't be taken back: if the reply is then cut short, or you replace the history, the model never gets its result and may ask for the same call again. So defer calls that aren't safe to run twice. See [`examples/tools_runner_deferred_streaming.py`](examples/tools_runner_deferred_streaming.py).
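
One way to apply that advice is to defer every call that isn't on an allowlist. The sketch below models the ordering only and does not use the SDK; `SAFE_TO_REPEAT` and `handle_reply` are hypothetical names.

```python
# Hypothetical allowlist: tools that are harmless if the model asks twice.
SAFE_TO_REPEAT = {"list_files"}


def handle_reply(calls, confirm, ran):
    """Hypothetical model of one streamed reply; returns False where the loop would break."""
    held = []
    for name in calls:  # each call finishes streaming in turn
        if name in SAFE_TO_REPEAT:
            ran.append(name)  # eager: runs now and can't be taken back
        else:
            held.append(name)  # deferred until the loop body ends
    if held and not confirm(held):
        return False  # held calls never run
    ran.extend(held)
    return True


declined, approved = [], []
handle_reply(["delete_file", "list_files"], lambda held: False, declined)
handle_reply(["delete_file", "list_files"], lambda held: True, approved)
print(declined)  # ['list_files']
print(approved)  # ['list_files', 'delete_file']
```

An allowlist fails safe: a tool you forget to classify is held rather than run early.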

The calls run one at a time, in the order the model moves on from them, and reading the stream waits while one runs. When a `resumption` token continues a turn that has calls waiting, those calls are held, and no call of the reply runs until your loop body ends. They then run, even if an earlier runner already ran them.

If you leave the loop early while a call is held, what happens to it depends on how you continue. Only a new runner on the same thread gives it an error result instead of running it; `until_done()`, or a runner you give the token, runs it. If the reply stopped at `max_tokens` or `server_timeout`, `until_done()` only stops holding the call, and the next runner on the thread runs it.
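
The outcomes for a call that was held when you left the loop can be summarized as a small state function. This is a reading of the rules above, not SDK code; `continue_run` and its string labels are hypothetical.

```python
CUT_SHORT = {"max_tokens", "server_timeout"}


def continue_run(state, how, stop_reason):
    """Hypothetical model. `state` is "held" or "released" (no longer held, not yet run)."""
    if how == "until_done":
        # After a reply that was cut short, the call is only released.
        return "released" if stop_reason in CUT_SHORT else "ran"
    if how == "runner_with_token":
        return "ran"
    if how == "new_runner_on_thread":
        # A call that is still held is answered with an error.
        return "error result" if state == "held" else "ran"
    raise ValueError(f"unknown way to continue: {how}")


print(continue_run("held", "new_runner_on_thread", "tool_use"))  # error result
after_until_done = continue_run("held", "until_done", "max_tokens")
print(continue_run(after_until_done, "new_runner_on_thread", "max_tokens"))  # ran
```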

A toolset call, such as a browser or computer action, also runs while the reply streams, and its toolset's `confirm` is still asked before it runs. Once a toolset's call is held, that toolset's later calls in the reply wait with it until your loop body ends. Once a toolset's call fails, that toolset's later calls in the reply are not run at all.
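
A minimal sketch of how holding and failing carry over within one toolset but not across toolsets. `plan_calls` and the call IDs are hypothetical, and the toolset's `confirm` step is left out.

```python
def plan_calls(calls, deferred, failing):
    """Hypothetical model: the state of each (call_id, toolset) when the stream ends."""
    waiting, failed, outcome = set(), set(), {}
    for call_id, toolset in calls:
        if toolset in failed:
            outcome[call_id] = "not run"  # an earlier call of this toolset failed
        elif toolset in waiting or call_id in deferred:
            waiting.add(toolset)  # later calls of this toolset wait too
            outcome[call_id] = "held"
        elif call_id in failing:
            failed.add(toolset)
            outcome[call_id] = "failed"
        else:
            outcome[call_id] = "ran"
    return outcome


calls = [("b1", "browser"), ("c1", "computer"), ("b2", "browser"), ("c2", "computer")]
outcome = plan_calls(calls, deferred={"b1"}, failing={"c1"})
print(outcome)  # {'b1': 'held', 'c1': 'failed', 'b2': 'held', 'c2': 'not run'}
```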

### Compacting the conversation

With the `compact-2026-09-04` beta you decide when a conversation is compacted: a request with the `compaction` param returns a single `compaction` block, which then replaces the messages it summarizes. In a tool runner, call `runner.compact_before_next_turn()` and the runner does this for you.

```py
runner = client.beta.messages.tool_runner(
    max_tokens=1024,
    model="claude-sonnet-5-6",
    betas=["compact-2026-09-04"],
    tools=[search_docs],
    messages=[{"role": "user", "content": "Find every page that mentions rate limits."}],
)
for message in runner:
    if message.usage.input_tokens > 100_000:
        runner.compact_before_next_turn()
```

The call only schedules the compaction. Once the current turn has finished, including any tool calls, the runner requests a summary, replaces its message history with the compaction response the API returns, and carries on. If the current turn is the last one, the runner compacts and then stops. If you call it before iterating, the compaction is the first request. A turn that was paused (`pause_turn`) is resumed and finished first.

The compaction response is yielded like any other message and doesn't count towards `max_iterations`. It has `stop_reason == "compaction"`, the summary is in `message.content[0].content`, and its top-level `usage.input_tokens` and `usage.output_tokens` are 0: what the compaction cost is in `usage.iterations`. Calling `compact_before_next_turn()` while handling that message does nothing, so a threshold like the one above doesn't compact twice.
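
The scheduling described above can be sketched with a pending flag. `ToyCompactingRunner` is a hypothetical stand-in, messages are plain dicts, and the token counts are made up for illustration.

```python
class ToyCompactingRunner:
    """Hypothetical model of when a scheduled compaction is sent."""

    def __init__(self, input_tokens_per_turn):
        self._turns = list(input_tokens_per_turn)
        self._pending = False
        self._handling_compaction = False

    def compact_before_next_turn(self):
        # Ignored while the compaction response itself is being handled.
        if not self._handling_compaction:
            self._pending = True

    def _compact_if_pending(self):
        if self._pending:
            self._pending = False
            self._handling_compaction = True
            yield {"stop_reason": "compaction", "input_tokens": 0}
            self._handling_compaction = False

    def __iter__(self):
        for index, tokens in enumerate(self._turns):
            yield from self._compact_if_pending()  # before the next turn
            last = index == len(self._turns) - 1
            yield {"stop_reason": "end_turn" if last else "tool_use", "input_tokens": tokens}
        yield from self._compact_if_pending()  # scheduled on the last turn


runner = ToyCompactingRunner([60_000, 120_000, 8_000])  # illustrative counts
reasons = []
for message in runner:
    reasons.append(message["stop_reason"])
    if message["input_tokens"] > 100_000:
        runner.compact_before_next_turn()
print(reasons)  # ['tool_use', 'tool_use', 'compaction', 'end_turn']
```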

`compact_before_next_turn()` takes the same config as the `compaction` param of `messages.create()`, for example to give your own summarization instructions:

```py
runner.compact_before_next_turn({"type": "summarize", "instructions": "Keep the page URLs found so far."})
```

A few things to know:

- Calling it again before the compaction runs replaces the pending one.
- The runner doesn't add the beta for you, so pass `betas=["compact-2026-09-04"]`.
- `context_management`, `stop_sequences`, a `tool_choice` that forces a tool (`any` or `tool`) and the output format (`output_format` or `output_config["format"]`, including the one in each of the `fallbacks`) are left out of the compaction request, because the API doesn't accept them together with `compaction`, and are sent again afterwards. `compact_before_next_turn()` raises if `context_management` has a `compact_*` edit.
- While you're handling the compaction response, `append_messages()` and replacing `messages` with `set_messages_params()` raise, because the compaction response is about to replace the messages. Other params can still be changed.
- If the API returns no summary, the runner logs a warning and keeps the history as it is.
- If the run ends on a turn that was cut short with tool calls whose results were never sent (`stop_reason == "max_tokens"`, for example), the pending compaction is skipped with a warning. With the resumption beta, the same goes for a turn whose last complete block is thinking or a server tool's call or result. It is also skipped if the run stops at `max_iterations` or you `break` out of the loop.
- The `compaction` param itself can't be set on a tool runner, because every request in the loop would compact again.
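
As a rough picture of which params are left out of the compaction request, here is a sketch over plain dicts. `compaction_params` is hypothetical.

```python
import copy


def compaction_params(params, config):
    """Hypothetical helper: build the compaction request without touching `params`."""
    request = copy.deepcopy(params)  # the original is sent again afterwards
    request.pop("context_management", None)
    request.pop("stop_sequences", None)
    if request.get("tool_choice", {}).get("type") in ("any", "tool"):
        del request["tool_choice"]  # only a forcing tool_choice is dropped
    request.pop("output_format", None)
    # Each fallback may carry its own output format.
    for target in [request, *request.get("fallbacks", [])]:
        target.get("output_config", {}).pop("format", None)
    request["compaction"] = config
    return request


params = {
    "max_tokens": 1024,
    "stop_sequences": ["END"],
    "tool_choice": {"type": "any"},
    "fallbacks": [{"output_config": {"format": {}}}],
}
request = compaction_params(params, {"type": "summarize"})
print(sorted(request))  # ['compaction', 'fallbacks', 'max_tokens']
```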

### Adding and removing tools during a run

Changing the `tools` param in the middle of a conversation misses the prompt cache for everything sent so far. With the `inline-tools-2026-09-15` beta a tool change is sent as a message instead, and `runner.add_tools()` and `runner.remove_tools()` do that for you. `tools` is sent exactly as you first passed it on every request.

```py
runner = client.beta.messages.tool_runner(
    max_tokens=1024,
    model="claude-sonnet-5-6",
    betas=["inline-tools-2026-09-15"],
    tools=[get_time],
    messages=[{"role": "user", "content": "Find a slot for a 30 minute call with Sam next week."}],
)
for message in runner:
    if calendar.just_connected():
        runner.add_tools(find_free_slots)
    if calendar.just_disconnected():
        runner.remove_tools(find_free_slots)  # or by name: "find_free_slots"
```

`add_tools()` takes function tools and raw tool definitions, as `tool_runner(tools=...)` does, but not a runnable toolset, a raw definition of a toolset the runner has, or a tool named like one of its toolsets. The whole definition is sent to the model either way.

- A function tool can be called from the request that carries its definition. If a tool of the same name is already there, the new function replaces it straight away: a call the model has already made in the message you're handling runs the new one.
- Raw definitions are for server tools, such as `{"type": "web_search_20250305", "name": "web_search"}`, which the API runs. The tool runner never runs one: a call to it gets a "not found" error result and a warning, and the runner stops running a function tool of the same name straight away.
- An `mcp_toolset` definition also needs its server in `mcp_servers`, which `add_tools()` doesn't change.

`remove_tools()` takes the tools themselves or their names.

- The tool stops being run straight away: a call the model already made in the message you're handling gets the same "not found" error result as a call to an unknown tool. To bring it back, pass it to `add_tools()` again.
- Removing a server tool only tells the model.
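
The local side of these rules behaves like a table from name to function that changes immediately. A minimal sketch under that reading; `ToyRegistry` is hypothetical, the error text is a placeholder, and toolsets and warnings are left out.

```python
class ToyRegistry:
    """Hypothetical model of which function tools the runner will run."""

    def __init__(self, *functions):
        self._functions = {func.__name__: func for func in functions}

    def add(self, tool):
        if callable(tool):
            self._functions[tool.__name__] = tool  # replaces a tool of the same name
        else:
            # A raw definition is never run here, and it displaces a function of that name.
            self._functions.pop(tool["name"], None)

    def remove(self, tool):
        name = tool if isinstance(tool, str) else tool.__name__
        self._functions.pop(name, None)

    def call(self, name):
        func = self._functions.get(name)
        if func is None:
            return {"is_error": True, "content": "not found"}  # placeholder wording
        return {"is_error": False, "content": func()}


def find_free_slots():
    return "Tuesday 10:00"  # made-up result


registry = ToyRegistry()
registry.add(find_free_slots)
added = registry.call("find_free_slots")
registry.remove("find_free_slots")
removed = registry.call("find_free_slots")
print(added["content"], "/", removed["content"])  # Tuesday 10:00 / not found
```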

A few things to know:

- Changes made while you're handling a message are sent together as one `role: "system"` message, in the order you made them, right after that turn's tool results. Changes made before iterating follow the initial messages.
- After a paused turn (`pause_turn`) the turn is sent back as it came, and the changes go out with the request after that.
- Changes still waiting when the run ends are never sent.
- The runner doesn't add the beta for you, so pass `betas=["inline-tools-2026-09-15"]`.
- Changing `tools` with `set_messages_params()` misses the prompt cache and gives the runner no new function tool to run: a call to a tool added this way, or taken out of `tools` this way, is answered "not found", and a tool given back as its definition still runs. Unless the runner was created with `thread=False`, the definitions sent cannot change during a run and the runner raises `AnthropicError`, so use `add_tools()` and `remove_tools()`.
- Use either these methods or `tool_addition` / `tool_removal` blocks you append yourself for a given tool, not both.
- In the rare case where a compaction response comes back without `tool_changes` even though the messages it summarized added or removed tools, the model goes back to the tools in `tools`, and the tool runner doesn't detect it. Call `add_tools()` / `remove_tools()` again after that compaction if you need the change restored.
- Runnable toolsets, such as a browser or computer toolset, can't be added or removed this way: a runner keeps the ones it was created with.
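
The timing of tool changes can be sketched as follows. `next_request` is hypothetical, compaction is left out, and plain strings stand in for the `tool_addition` / `tool_removal` blocks.

```python
def next_request(history, reply, stop_reason, tool_results, pending):
    """Hypothetical model: returns (messages to send or None, changes still waiting)."""
    messages = [*history, {"role": "assistant", "content": reply}]
    if stop_reason == "pause_turn":
        return messages, pending  # sent back as it came; the changes wait
    if stop_reason != "tool_use":
        return None, pending  # the run ends, so the changes are never sent
    messages.append({"role": "user", "content": tool_results})
    if pending:
        # One system message, in the order the changes were made.
        messages.append({"role": "system", "content": list(pending)})
    return messages, []


# Plain strings stand in for the blocks.
pending = [
    "add find_free_slots",
    "remove get_time",
]
history = [{"role": "user", "content": "Find a slot."}]
paused, pending = next_request(history, "working", "pause_turn", [], pending)
sent, pending = next_request(paused, "calling", "tool_use", ["result"], pending)
print([m["role"] for m in sent])  # ['user', 'assistant', 'assistant', 'user', 'system']
```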

## Browser toolset

The browser toolset has its own guide, [browser-toolset.md](browser-toolset.md): subclassing `BetaAbstractBrowserToolset20260801` (or its async twin) to drive a real browser, its options, policies and result types, and how to run one safely.

## Computer toolset

The computer toolset has its own guide, [computer-toolset.md](computer-toolset.md): subclassing `BetaAbstractComputerToolset20260801` (or its async twin) to drive a desktop, its options and result types, coordinate scaling, the image-size limit, and how to run one safely.

## ToolError

To report an error from a tool back to the model, raise a `ToolError`. Unlike a plain exception, `ToolError` accepts content blocks, allowing you to include images or other structured content in the error response:

```py
from anthropic import beta_tool
from anthropic.lib.tools import ToolError

@beta_tool
def take_screenshot(url: str) -> str:
    """Take a screenshot of a URL."""
    # `is_valid_url` and `capture` are your own helpers
    if not is_valid_url(url):
        raise ToolError(f"Invalid URL: {url}")
    result = capture(url)
    if result.error:
        # Include the error screenshot so the model can see what went wrong
        raise ToolError([
            {"type": "text", "text": f"Failed to load page: {result.error}"},
            {"type": "image", "source": {"type": "base64", "data": result.screenshot, "media_type": "image/png"}},
        ])
    return result.data
```

If a plain exception is raised, its `repr()` will be sent to the model as a text error and logged. `ToolError` is not logged since it represents an intentional error response. From a browser or computer toolset, only a `ToolError`'s text blocks are sent.
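
A minimal sketch of how those cases could map to an error `tool_result` block. `ToyToolError` and `error_result` are hypothetical stand-ins for the SDK's own handling, and the log message is a placeholder.

```python
import logging

logger = logging.getLogger(__name__)


class ToyToolError(Exception):
    """Hypothetical stand-in for ToolError: carries text or content blocks."""

    def __init__(self, content):
        super().__init__(content)
        self.content = content


def error_result(tool_use_id, exc, from_toolset=False):
    """Hypothetical helper: turn an exception into an error result for the model."""
    if isinstance(exc, ToyToolError):
        content = exc.content  # intentional, so it is not logged
        if from_toolset and not isinstance(content, str):
            content = [block for block in content if block["type"] == "text"]
    else:
        logger.error("Tool call failed: %r", exc)  # placeholder wording
        content = repr(exc)
    return {"type": "tool_result", "tool_use_id": tool_use_id, "content": content, "is_error": True}


plain = error_result("toolu_example", ValueError("bad input"))
print(plain["content"])  # ValueError('bad input')

blocks = [{"type": "text", "text": "Failed to load page"}, {"type": "image", "source": {}}]
from_browser = error_result("toolu_example", ToyToolError(blocks), from_toolset=True)
print(len(from_browser["content"]))  # 1
```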
